A multi-search RAG pipeline

Lesson 39 · 7 min

Once semantic search (vector embeddings) and lexical search (BM25) each work on their own, the next step is to combine them into a single search pipeline. This hybrid approach draws on both methods: embeddings match on meaning, while BM25 matches on exact terms such as an incident ID.

[Figure: The user question about INC-2023-Q4-011 runs through semantic and lexical search in parallel, then their results merge.]

Building a Unified Interface

The two search implementations expose nearly identical APIs: each has an add_document() method and a search() method. That consistency makes it straightforward to wrap them in a single Retriever class that coordinates the two.

[Figure: VectorIndex and BM25Index each have add_document, which adds a text chunk, and search, which returns chunks and scores.]
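One way to make this shared contract explicit is a structural type. In the sketch below, documents are dictionaries (Dict[str, Any]), and search() takes a result count k and returns (document, score) pairs, best first. WordOverlapIndex is a hypothetical name, and the word-overlap scoring is a toy stand-in, not BM25 or an embedding search.

```python
from typing import Any, Dict, Protocol, runtime_checkable


@runtime_checkable
class SearchIndex(Protocol):
    """The interface both indexes share."""

    def add_document(self, document: Dict[str, Any]) -> None: ...

    def search(self, query_text: str, k: int = 1) -> list[tuple[Dict[str, Any], float]]: ...


class WordOverlapIndex:
    """Hypothetical toy index: the score is the number of words shared with the query."""

    def __init__(self) -> None:
        self._docs: list[Dict[str, Any]] = []

    def add_document(self, document: Dict[str, Any]) -> None:
        self._docs.append(document)

    def search(self, query_text: str, k: int = 1) -> list[tuple[Dict[str, Any], float]]:
        terms = set(query_text.lower().split())
        scored = [(doc, float(len(terms & set(doc["content"].lower().split())))) for doc in self._docs]
        scored.sort(key=lambda pair: pair[1], reverse=True)  # best match first
        return scored[:k]


index = WordOverlapIndex()
index.add_document({"content": "incident report for the security team"})
index.add_document({"content": "quarterly budget summary"})

print(isinstance(index, SearchIndex))     # True
print(index.search("security incident"))  # [({'content': 'incident report for the security team'}, 2.0)]
```

No inheritance is needed: any class with those two methods satisfies the protocol. Note that isinstance() on a runtime-checkable protocol only confirms the methods exist, not that their signatures match.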

The Retriever acts as a coordinator that:

  • Receives a user's question
  • Forwards it to both the VectorIndex and BM25Index
  • Collects results from both systems
  • Merges the results using a ranking algorithm

[Figure: Diagram of the Retriever. A user question goes to both the VectorIndex and the BM25Index, whose results are merged.]
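The forward-and-collect steps can be sketched as follows. fan_out and CannedIndex are hypothetical names, the scores are made up, and using a thread pool is just one option (a plain loop works too).

```python
from concurrent.futures import ThreadPoolExecutor


class CannedIndex:
    """Hypothetical stand-in for an index: ignores the query and returns fixed results."""

    def __init__(self, results):
        self._results = results

    def search(self, query_text, k=3):
        return self._results[:k]


def fan_out(indexes, query_text, k=3):
    """Hypothetical helper: send one question to every index, collect one list per index."""
    with ThreadPoolExecutor(max_workers=len(indexes)) as pool:
        # map() yields results in input order, so list i belongs to index i.
        return list(pool.map(lambda index: index.search(query_text, k=k), indexes))


# Made-up scores, for illustration only.
vector_index = CannedIndex([("chunk A", 0.9), ("chunk B", 0.4)])
bm25_index = CannedIndex([("chunk B", 7.0), ("chunk A", 2.0)])

all_results = fan_out([vector_index, bm25_index], "what happened with INC-2023-Q4-011?")
print(all_results)
```

Keeping one result list per index, rather than concatenating them, preserves each chunk's position in each list, which is what the merge step needs.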

Reciprocal Rank Fusion

The challenge is merging results from different search methods. Each system scores documents in its own way and on its own scale, so the raw scores are not comparable and you can't simply add them. Instead, we use a technique called Reciprocal Rank Fusion (RRF), which ignores the scores and uses only each document's rank.

[Figure: VectorIndex and BM25Index result tables for the example below, each with a score column, such as 0.234 and 0.184 at rank 1.]
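A small sketch of why adding raw scores is fragile, using made-up numbers and assuming higher is better in both systems. Rescaling one system's scores leaves its ranking unchanged, yet it flips the winner of the summed score. The helper names are hypothetical.

```python
def best_by_sum(scores_a, scores_b):
    """Hypothetical helper: the document with the largest summed raw score."""
    return max(scores_a, key=lambda doc: scores_a[doc] + scores_b[doc])


def ranking(scores):
    """Hypothetical helper: documents ordered from highest to lowest score."""
    return sorted(scores, key=scores.get, reverse=True)


# Made-up scores; higher is assumed to be better in both systems.
vector = {"A": 0.9, "B": 0.2}
bm25 = {"A": 3.0, "B": 6.0}
bm25_rescaled = {doc: score / 10 for doc, score in bm25.items()}

print(best_by_sum(vector, bm25))                # B
print(best_by_sum(vector, bm25_rescaled))       # A
print(ranking(bm25) == ranking(bm25_rescaled))  # True
```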

Here's how RRF works with a practical example. Suppose your VectorIndex returns results ranked as: Section 2, Section 7, Section 6. Meanwhile, your BM25Index returns: Section 6, Section 2, Section 7.

[Figure: The ranked results from VectorIndex and BM25Index combined into one table of each text chunk's rank from both indexes.]

To merge these results, you create a combined table showing each text chunk's rank from both systems:

  Text chunk    Rank from vector    Rank from BM25
  Section 2     1                   2
  Section 7     2                   3
  Section 6     3                   1

[Figure: The same table with each section's RRF score added; a higher score means a more relevant chunk.]
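Building that table from the two ranked lists might look like this minimal sketch. rank_table is a hypothetical helper, and recording None for a chunk that an index did not return is an assumption.

```python
def rank_table(*rankings):
    """Hypothetical helper: map each chunk to its 1-based rank in every ranking."""
    table = {}
    for i, ranking in enumerate(rankings):
        for rank, doc in enumerate(ranking, start=1):
            # Assumption: None marks a chunk that is absent from a ranking.
            table.setdefault(doc, [None] * len(rankings))[i] = rank
    return table


vector_ranking = ["Section 2", "Section 7", "Section 6"]
bm25_ranking = ["Section 6", "Section 2", "Section 7"]

table = rank_table(vector_ranking, bm25_ranking)
print(table)  # {'Section 2': [1, 2], 'Section 7': [2, 3], 'Section 6': [3, 1]}
```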

The RRF formula calculates a score for each document:

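$$
\mathrm{RRF\_score}(d) = \sum_{i} \frac{1}{k + \mathrm{rank}_i(d)}
$$

Here rank_i(d) is the rank of document d in the i-th ranking system (starting at 1), the sum runs over all ranking systems, and k is a constant. It is typically 60, though k = 1 spreads the scores further apart and makes the example easier to follow.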

[Figure: The Reciprocal Rank Fusion formula and a table of three sections' vector rank, BM25 rank, and score, where higher is more relevant.]
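To see what k controls, it may help to compare how much a rank-1 result contributes relative to a rank-10 result. The symbol w_k(r), one term of the sum for rank r, is introduced here only for illustration.

$$
w_k(r) = \frac{1}{k + r}, \qquad \frac{w_k(1)}{w_k(10)} = \frac{k + 10}{k + 1}
$$

$$
k = 1:\ \frac{11}{2} = 5.5 \qquad\qquad k = 60:\ \frac{70}{61} \approx 1.15
$$

A small k lets a top rank in one system dominate; a large k flattens the curve, so appearing in several rankings matters more than winning one.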

With k = 1, the score for each text chunk (vector term plus BM25 term) is:

  • Section 2: 1.0/(1+1) + 1.0/(1+2) = 0.833
  • Section 7: 1.0/(1+2) + 1.0/(1+3) = 0.583
  • Section 6: 1.0/(1+3) + 1.0/(1+1) = 0.75

Sorting by score from highest to lowest gives the final ranking: Section 2 (first), Section 6 (second), Section 7 (third).

  Text chunk    Rank from vector    Rank from BM25    Score    Final rank
  Section 2     1                   2                 0.833    1
  Section 6     3                   1                 0.750    2
  Section 7     2                   3                 0.583    3

A higher score means a more relevant chunk.
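The arithmetic above can be checked with a minimal sketch of the formula. The function name rrf is hypothetical, and it assumes a chunk missing from a ranking simply contributes nothing for that ranking.

```python
from collections import defaultdict


def rrf(rankings, k=60):
    """Hypothetical helper: fuse best-first rankings with Reciprocal Rank Fusion."""
    scores = defaultdict(float)
    for ranking in rankings:
        for rank, doc in enumerate(ranking, start=1):  # ranks start at 1
            # Assumption: chunks absent from a ranking get no term for it.
            scores[doc] += 1.0 / (k + rank)
    return sorted(scores.items(), key=lambda pair: pair[1], reverse=True)


vector_ranking = ["Section 2", "Section 7", "Section 6"]
bm25_ranking = ["Section 6", "Section 2", "Section 7"]

fused = rrf([vector_ranking, bm25_ranking], k=1)
for doc, score in fused:
    print(f"{doc}: {score:.3f}")
# Section 2: 0.833
# Section 6: 0.750
# Section 7: 0.583
```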

Implementation

The Retriever class implementation is straightforward:

python
class Retriever:
    def __init__(self, *indexes):
        self._indexes = list(indexes)
    
    def add_document(self, document):
        for index in self._indexes:
            index.add_document(document)
    
    def search(self, query_text, k=1, k_rrf=60):
        # Get results from all indexes
        all_results = []
        for idx, results in enumerate(all_results):
            for rank, (doc, _) in enumerate(results):
                # Track document ranks across systems
                # Apply RRF formula
                # Return merged, sorted results

[Figure: The Retriever class in a notebook, raising errors for no indexes, non-string query text, non-positive k, and negative k_rrf.]
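Those four checks could be written along these lines. The helper names, exception types, and messages are assumptions rather than the notebook's exact code.

```python
def validate_indexes(indexes):
    """Hypothetical helper for __init__; the exception type is an assumption."""
    if not indexes:
        raise ValueError("At least one index must be provided.")


def validate_search_args(query_text, k, k_rrf):
    """Hypothetical helper for search(); the exception types are assumptions."""
    if not isinstance(query_text, str):
        raise TypeError("query_text must be a string.")
    if k <= 0:
        raise ValueError("k must be positive.")
    if k_rrf < 0:
        # With 1-based ranks, k_rrf >= 0 keeps every denominator at 1 or more.
        raise ValueError("k_rrf must be non-negative.")


validate_search_args("what happened with INC-2023-Q4-011?", k=1, k_rrf=60)  # passes silently

try:
    validate_search_args("query", k=1, k_rrf=-1)
except ValueError as error:
    print(error)  # k_rrf must be non-negative.
```

The k_rrf check guards the formula itself: k_rrf = -1 would make the denominator zero for a rank-1 result.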

The key insight is that RRF builds a unified ranking from how well each document places across all search systems, rather than relying on any single system's scores.
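A quick worked example of that effect, with k = 60 and three hypothetical documents: A is second in both rankings, B is first in one and fifth in the other, and C is first in one and absent from the other (assumed to contribute nothing there).

$$
\begin{aligned}
\mathrm{RRF\_score}(A) &= \frac{1}{60+2} + \frac{1}{60+2} \approx 0.0323 \\
\mathrm{RRF\_score}(B) &= \frac{1}{60+1} + \frac{1}{60+5} \approx 0.0318 \\
\mathrm{RRF\_score}(C) &= \frac{1}{60+1} \approx 0.0164
\end{aligned}
$$

A never ranks first, yet it wins because both systems place it near the top.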

Testing the Hybrid Approach

For a query like "what happened with INC-2023-Q4-011?", the hybrid approach returns better results than either method alone. Where pure vector search returned unexpected chunks, the hybrid search puts the cybersecurity incident report first, followed by the related software engineering content.

[Figure: Notebook output. Section 10 (Cybersecurity Analysis) scores about 0.0325, Section 2 about 0.0320, and Section 5 about 0.0308.]
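These scores look small and tightly packed, which is expected at the default k_rrf = 60. Assuming the notebook used that default with two indexes and 1-based ranks, this sketch works backward to the rank pairs consistent with a rounded score. candidate_ranks is a hypothetical helper, and it cannot tell which index gave which rank.

```python
from itertools import combinations_with_replacement


def candidate_ranks(score, k_rrf=60, max_rank=10):
    """Hypothetical helper: unordered rank pairs whose RRF score rounds to `score`."""
    # Assumption: two indexes, both returning the chunk within the top max_rank.
    pairs = combinations_with_replacement(range(1, max_rank + 1), 2)
    return [
        (a, b) for a, b in pairs
        if round(1 / (k_rrf + a) + 1 / (k_rrf + b), 4) == score
    ]


print(round(2 / 61, 4))         # 0.0328, the maximum: rank 1 in both indexes
print(candidate_ranks(0.0325))  # [(1, 2)]
print(candidate_ranks(0.0320))  # [(1, 4), (2, 3)]
```

Under those assumptions, Section 10 was first in one index and second in the other. RRF scores are useful for ordering results, not as an absolute measure of relevance.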

Extensibility

The strength of this design is its modularity. Because every search index implements the same interface (add_document() and search()), adding a new search method means passing one more index to the Retriever. A different embedding model, a specialized domain search, or any other retrieval technique plugs into the hybrid pipeline without changes to the merge logic, as long as it follows that API.

[Figure: The Retriever sends the question to VectorIndex, BM25Index, and a third box labeled ???Index, then merges the results.]
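As a sketch of plugging in an extra index, the example below adds an exact-match search for incident IDs next to a toy word-overlap search. ScoredIndex, fuse, both scoring functions, the ID pattern, and the two documents are all hypothetical; the point is that the fusion code does not change when an index is added.

```python
import re


class ScoredIndex:
    """Hypothetical index built from any scoring function score(query, document)."""

    def __init__(self, score):
        self._score = score
        self._docs = []

    def add_document(self, document):
        self._docs.append(document)

    def search(self, query_text, k=3):
        scored = [(doc, self._score(query_text, doc)) for doc in self._docs]
        hits = [pair for pair in scored if pair[1] > 0]  # drop non-matches
        return sorted(hits, key=lambda pair: pair[1], reverse=True)[:k]


def word_overlap(query, doc):
    """Toy scorer: number of distinct tokens shared by the query and the document."""
    query_tokens = set(re.findall(r"[\w-]+", query.lower()))
    doc_tokens = set(re.findall(r"[\w-]+", doc.lower()))
    return len(query_tokens & doc_tokens)


def incident_id_match(query, doc):
    """Toy scorer: query IDs found in the document (pattern assumed from INC-2023-Q4-011)."""
    return sum(incident_id in doc for incident_id in re.findall(r"INC-\d{4}-Q\d-\d{3}", query))


def fuse(indexes, query_text, k_rrf=60):
    """Hypothetical helper: RRF over any number of indexes, best document first."""
    scores = {}
    for index in indexes:
        for rank, (doc, _) in enumerate(index.search(query_text), start=1):
            scores[doc] = scores.get(doc, 0.0) + 1.0 / (k_rrf + rank)
    return sorted(scores, key=scores.get, reverse=True)


words, ids = ScoredIndex(word_overlap), ScoredIndex(incident_id_match)
for doc in ["what happened with the release schedule", "breach summary for INC-2023-Q4-011"]:
    words.add_document(doc)
    ids.add_document(doc)

query = "what happened with INC-2023-Q4-011?"
print(fuse([words], query)[0])       # what happened with the release schedule
print(fuse([words, ids], query)[0])  # breach summary for INC-2023-Q4-011
```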

Hybrid search improves retrieval accuracy by combining the semantic understanding of vector search with the exact keyword matching of lexical search, using RRF to merge the two rankings without comparing their raw scores.