A typical prompt evaluation workflow gives you a systematic way to measure your prompts objectively and improve them. There are many ways to assemble these workflows, and many open source and paid tools can help, but understanding the core process lets you start small and scale up as needed.

[Figure: The five steps of the prompt eval workflow, from drafting a prompt to changing the prompt and repeating.]

Step 1: Draft Your Initial Prompt

Start by writing out a basic prompt that you want to improve. For this example, we'll use a simple prompt structure:

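```python
# Example input; any question from the evaluation dataset can go here
question = "What's 2+2?"

prompt = f"""
Please answer the user's question:

{question}
"""
```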

[Figure: The initial prompt draft, with a note that we will not know if it is effective until we evaluate it objectively.]

This draft is our baseline. We won't know whether it's effective until we evaluate it with an objective method.

Step 2: Create an Evaluation Dataset

Your evaluation dataset contains the sample inputs that you'll feed into your prompt. Since our prompt has only one input (the user's question), the dataset is simply a collection of different questions to test with.

[Figure: The "Create an Eval Dataset" step, with a "Question" column holding the three sample questions.]

Each question in the dataset will be merged with our prompt. You can assemble a dataset by hand or generate one using Claude. Real-world evaluations might have tens, hundreds, or even thousands of records, but we'll start with just three questions for this example:

  • What's 2+2?
  • How do I make oatmeal?
  • How far away is the Moon?
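
One simple way to hold these questions in code is a list of records. This is a minimal sketch; the `question` field name and the use of JSON for storage are assumptions, not requirements of the workflow.

```python
import json

# One record per test case. The "question" key is an assumed field name.
dataset = [
    {"question": "What's 2+2?"},
    {"question": "How do I make oatmeal?"},
    {"question": "How far away is the Moon?"},
]

# Serialize to JSON (an assumed storage format) and read it back.
serialized = json.dumps(dataset, indent=2)
restored = json.loads(serialized)

print(len(restored))  # 3
```

Using records instead of bare strings leaves room for extra fields if your prompt later takes more than one input.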

Step 3: Feed Through Claude

Take each question from your dataset and merge it with your prompt template to create complete prompts. Then send each one to Claude and collect the responses.

[Figure: A prompt with a question placeholder, three test questions such as "What's 2+2?", and Claude's replies such as "2 + 2 = 4".]

For example, substituting "What's 2+2?" for the placeholder produces a complete prompt that Claude can respond to. Repeat this process for every record in your dataset, and you'll get back responses like "2 + 2 = 4", instructions for making oatmeal, and information about the Moon's distance.
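
The merge-and-send loop might look like the sketch below. The names `run_prompts`, `ask_model`, and `fake_model` are hypothetical. `ask_model` is assumed to be any function that takes a prompt and returns Claude's reply as text, and a stub stands in for it here so the example runs offline.

```python
from typing import Callable

# A plain string (not an f-string), so the placeholder can be filled in later.
TEMPLATE = """
Please answer the user's question:

{question}
"""


def run_prompts(
    template: str, questions: list[str], ask_model: Callable[[str], str]
) -> list[dict[str, str]]:
    """Merge each question into the template and collect the replies."""
    results = []
    for question in questions:
        prompt = template.format(question=question)
        results.append({"question": question, "answer": ask_model(prompt)})
    return results


def fake_model(prompt: str) -> str:
    """Hypothetical stand-in for a real call to Claude."""
    return "2 + 2 = 4" if "2+2" in prompt else "(placeholder answer)"


questions = ["What's 2+2?", "How do I make oatmeal?", "How far away is the Moon?"]
results = run_prompts(TEMPLATE, questions, fake_model)
print(results[0]["answer"])  # 2 + 2 = 4
```

An f-string is evaluated as soon as it is defined, so this sketch uses `str.format` to reuse one template across every record. In practice you would replace `fake_model` with a function that calls Claude through its API.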

Step 4: Feed Through a Grader

Now comes the crucial step: objectively scoring Claude's responses. Take each question-answer pair and feed it into a grader that evaluates the quality of the response.

[Figure: The grader stage of the eval pipeline. The three question-answer pairs go into a grader and are scored 10, 4, and 9.]

The grader assigns scores (typically 1-10) based on response quality:

  • 10 = Perfect answer, no room for improvement
  • 4 = Definitely room for improvement
  • 1 = Poor or incorrect response
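
A grader can be built in several ways. One possibility, assumed here purely for illustration, is to ask a model for a score on this scale and then validate its reply. The grading prompt wording and the names `grade` and `ask_grader` are hypothetical.

```python
from typing import Callable

# Hypothetical grading prompt based on the 1-10 scale.
GRADER_TEMPLATE = """Rate the answer from 1 (poor or incorrect) to 10 (perfect).

Question: {question}
Answer: {answer}

Reply with only the number."""


def grade(question: str, answer: str, ask_grader: Callable[[str], str]) -> int:
    """Return a score from 1 to 10 for one question-answer pair."""
    reply = ask_grader(GRADER_TEMPLATE.format(question=question, answer=answer))
    score = int(reply.strip())  # Raises ValueError if the reply is not an integer
    if not 1 <= score <= 10:
        raise ValueError(f"score out of range: {score}")
    return score


# A stub grader that always replies "10" stands in for a real model call.
score = grade("What's 2+2?", "2 + 2 = 4", lambda prompt: "10")
print(score)  # 10
```

Raising an error on a malformed reply keeps bad values from silently distorting the overall score.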

In our example, the responses might score 10, 4, and 9 respectively. Average these scores to get an overall performance metric: (10 + 4 + 9) / 3 = 7.666..., which we'll report as 7.66.

[Figure: The first four eval stages, with the grader scoring answers such as "Add hot water to dry oatmeal." and averaging the scores.]
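
As a quick check of the arithmetic, here is a minimal sketch of the averaging step using the example scores. Truncating the mean to two decimal places gives 7.66.

```python
import math
from statistics import fmean

scores = [10, 4, 9]  # Example scores for the three responses
average = fmean(scores)  # 23 / 3

# Truncate to two decimal places rather than round.
truncated = math.floor(average * 100) / 100

print(truncated)         # 7.66
print(f"{average:.2f}")  # 7.67
```

Either convention works as long as you apply it consistently; comparing the unrounded values avoids the question entirely.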

Step 5: Change Prompt and Repeat

With your baseline score established, you can now iterate on your prompt. Try adding more specific instructions to guide Claude's responses:

[Figure: The five-step eval workflow with the last step, "Change Prompt and Repeat", highlighted alongside the revised prompt.]

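```python
# Example input; any question from the evaluation dataset can go here
question = "What's 2+2?"

# The last line of the prompt is the new instruction
prompt = f"""
Please answer the user's question:

{question}

Answer the question with ample detail
"""
```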

Run this revised prompt through the pipeline again with the same dataset and grader, then compare the average scores to see which version performs better.
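
Wrapping the merge, send, grade, and average steps in one function makes each rerun a single call. In this sketch, `evaluate`, `fake_model`, and `fake_grade` are hypothetical names, and the two stubs return artificial values that only exercise the plumbing; they are not real evaluation results.

```python
from statistics import fmean
from typing import Callable


def evaluate(
    template: str,
    questions: list[str],
    ask_model: Callable[[str], str],
    grade: Callable[[str, str], int],
) -> float:
    """Run every question through the template and return the mean score."""
    scores = []
    for question in questions:
        answer = ask_model(template.format(question=question))
        scores.append(grade(question, answer))
    return fmean(scores)


def fake_model(prompt: str) -> str:
    """Hypothetical stub: the reply depends only on the added instruction."""
    return "detailed answer" if "ample detail" in prompt else "short answer"


def fake_grade(question: str, answer: str) -> int:
    """Hypothetical stub: returns arbitrary fixed scores."""
    return 8 if answer == "detailed answer" else 5


base = "Please answer the user's question:\n\n{question}\n"
templates = {
    "v1": base,
    "v2": base + "\nAnswer the question with ample detail\n",
}
questions = ["What's 2+2?", "How do I make oatmeal?", "How far away is the Moon?"]

# Only the template changes between runs; the dataset and grader stay fixed.
averages = {
    name: evaluate(template, questions, fake_model, fake_grade)
    for name, template in templates.items()
}
print(averages)  # {'v1': 5.0, 'v2': 8.0}
```

Passing the model and grader in as arguments lets you swap the stubs for real calls without touching the evaluation loop.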

Prompt Scoring and Iteration

The power of this workflow is that every prompt version gets an objective score. You can compare scores across iterations and either keep the best-performing version or continue iterating in search of a better one.

[Figure: Prompt v1 scored 7.66; prompt v2, which adds "Answer the question with ample detail", scored 8.7.]

In our example:

  • Prompt v1 scored 7.66
  • Prompt v2 scored 8.7

The higher score for v2 suggests that adding "Answer the question with ample detail" improved the prompt's performance across our test cases.
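
Once each version has a score, picking a winner can be as simple as the sketch below. The scores are the ones from our example; the dictionary layout and variable names are assumptions.

```python
# Average score per prompt version (assumed layout, example scores).
version_scores = {"v1": 7.66, "v2": 8.7}

# Select the version with the highest average score.
best = max(version_scores, key=version_scores.get)

# Measure how far the best version moved from the v1 baseline.
gain = version_scores[best] - version_scores["v1"]

print(f"{best} (+{gain:.2f})")  # v2 (+1.04)
```

With only three questions, a single score has a large effect on the average, so a larger dataset makes this comparison more trustworthy.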

This systematic approach lets you measure prompt improvements objectively instead of relying on subjective judgment. Start with a simple implementation and add more sophisticated evaluation criteria as your needs grow.