When you build applications with AI models, you need to understand how data flows from the user's input to the AI-generated response. Let's walk through how this works with AWS Bedrock and see what happens behind the scenes of a typical chat application.

How Chat Applications Work

Imagine you're building a web app with a simple chat interface. A user types "Define quantum computing" and clicks Send. Here's what that looks like from the user's side:

[Figure: Chat interface with a message from "You" reading "Define quantum computing", a blank input box, and a "Send" button.]

The user sees a clean interface, but there's a whole system working behind the scenes to generate that response.

[Figure: Chat app where the AI reply says quantum computing can solve some problems much faster than classical computers.]
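
To make that hidden system a little more concrete, here's a minimal sketch of what your server might do with the browser's request. It assumes the browser and server exchange JSON with "message" and "reply" fields; those field names, `handle_chat_request`, and `placeholder_generate` are all hypothetical, and the placeholder only echoes its input instead of calling a model.

```python
import json
from typing import Callable


def handle_chat_request(body: bytes, generate: Callable[[str], str]) -> bytes:
    """Hypothetical handler: turn the browser's request body into a response body."""
    # Assumption: the browser sends JSON shaped like {"message": "..."}.
    user_text = json.loads(body)["message"]

    # The server delegates text generation to whatever callable it was given.
    reply_text = generate(user_text)

    # Assumption: the browser expects JSON shaped like {"reply": "..."}.
    return json.dumps({"reply": reply_text}).encode("utf-8")


def placeholder_generate(text: str) -> str:
    """Hypothetical stand-in for the model call; it only echoes the input."""
    return f"(model reply to: {text})"


request_body = json.dumps({"message": "Define quantum computing"}).encode("utf-8")
response_body = handle_chat_request(request_body, placeholder_generate)
print(response_body.decode("utf-8"))
# {"reply": "(model reply to: Define quantum computing)"}
```

In this sketch the browser only exchanges text with your server. Everything that produces the reply sits behind the `generate` argument.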

The Request Flow

When a user submits text, here's the journey that message takes:

[Figure: The user message going from the chat interface to the Bedrock client on your server, then to AWS Bedrock, as described below.]

  1. User submits their message through your web interface
  2. Your server receives the request containing that text
  3. Your server uses the Bedrock client to make a request to AWS Bedrock
  4. The request includes the user message and a model ID that selects which model to run (such as Claude Haiku or Claude Sonnet)
  5. The chosen model processes the request and generates text
  6. AWS Bedrock sends back an assistant message containing the generated response
  7. Your server forwards this response back to the user's browser
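
Steps 3 through 6 can be sketched in a few lines. This is a minimal sketch, assuming your server calls the Bedrock Converse API through the Python SDK (boto3), which is one of several ways to reach Bedrock. The model ID is a placeholder, and `get_assistant_reply` and `FakeBedrockClient` are hypothetical names. The fake client imitates only the part of the response shape used here, so the example runs without AWS credentials.

```python
from typing import Any

MODEL_ID = "your-model-id"  # Placeholder: not a real Bedrock model ID.


def get_assistant_reply(client: Any, model_id: str, user_text: str) -> str:
    """Hypothetical helper: send one user message and return the reply text."""
    # Step 4: the request carries the user message and a model ID.
    user_message = {"role": "user", "content": [{"text": user_text}]}

    # Step 3: call Bedrock (assumption: a client exposing the Converse API).
    response = client.converse(modelId=model_id, messages=[user_message])

    # Step 6: the response contains an assistant message made of content blocks.
    assistant_message = response["output"]["message"]
    return "".join(
        block["text"] for block in assistant_message["content"] if "text" in block
    )


class FakeBedrockClient:
    """Hypothetical offline stand-in; it echoes the prompt instead of generating text."""

    def converse(self, modelId: str, messages: list) -> dict:
        # Step 5 would happen here, inside Bedrock.
        prompt = messages[-1]["content"][0]["text"]
        text = f"[{modelId}] reply to: {prompt}"
        return {
            "output": {
                "message": {"role": "assistant", "content": [{"text": text}]}
            }
        }


reply = get_assistant_reply(FakeBedrockClient(), MODEL_ID, "Define quantum computing")
print(reply)
# [your-model-id] reply to: Define quantum computing
```

To try it against the real service, you would pass `boto3.client("bedrock-runtime")` in place of the fake client, with your AWS credentials and region configured and a model ID your account can access. The returned string is what your server forwards to the browser in step 7.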

[Figure: Round trip of "Define quantum computing" from a chat box through your server's Bedrock client to AWS Bedrock and back.]