Now that we have one tool working, it's time to add the two remaining tools that complete our project: add_duration_to_datetime and set_reminder. With the foundation already in place, each new tool takes only a few lines of code.

Three tools are needed: one to get the current date and time, one to add a duration to a date and time (arithmetic that Claude doesn't always get right on its own), and one to set a reminder.

Pre-built Functions and Schemas

To save time, both new functions are already implemented for you, along with their JSON schemas. You can find them in the earlier code cells:

  • add_duration_to_datetime - Handles date arithmetic for various time units
  • set_reminder - Creates a reminder (for now it only prints the reminder, but it could be extended to call a real reminder system)

Notebook cell defining add_duration_to_datetime, with branches for units such as "seconds", "days" and "months".
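
To see why the function branches on the unit, here is a minimal sketch of how such date arithmetic might look. It is not the notebook's code: the parameter names (datetime_str, duration, unit, input_format), the extra units, and the ISO-formatted return value are all assumptions.

```python
import calendar
from datetime import datetime, timedelta


# Assumed signature; the notebook's parameter names may differ.
def add_duration_to_datetime(datetime_str, duration=0, unit="days", input_format="%Y-%m-%d"):
    start = datetime.strptime(datetime_str, input_format)

    if unit in ("seconds", "minutes", "hours", "days", "weeks"):
        # Fixed-length units map directly onto timedelta keyword arguments.
        result = start + timedelta(**{unit: duration})
    elif unit == "months":
        # Months vary in length, so compute the target year and month by hand.
        index = start.month - 1 + duration
        year = start.year + index // 12
        month = index % 12 + 1
        # Clamp the day so that, for example, January 31 maps to the end of February.
        day = min(start.day, calendar.monthrange(year, month)[1])
        result = start.replace(year=year, month=month, day=day)
    else:
        raise ValueError(f"Unsupported unit: {unit}")

    return result.isoformat()


print(add_duration_to_datetime("2025-01-31", 1, "months"))  # 2025-02-28T00:00:00
```

Months need their own branch because timedelta only accepts fixed-length units and has no months argument.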

Each function's JSON schema tells Claude which parameters the tool expects and what type each one must be.
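
As a rough sketch of how a function and its schema pair up, set_reminder might look like this. The parameter names content and timestamp, the message text, and the descriptions are hypothetical, and the schema uses a toolSpec containing the name, description, and inputSchema.

```python
# Hypothetical parameters: content and timestamp.
def set_reminder(content, timestamp):
    message = f"Reminder set for {timestamp}: {content}"
    print(message)  # A real version would call a reminder service here.
    return message


# The toolSpec contains the name, description, and inputSchema.
set_reminder_schema = {
    "toolSpec": {
        "name": "set_reminder",
        "description": "Creates a reminder with the given text at the given time.",
        "inputSchema": {
            "json": {
                "type": "object",
                "properties": {
                    "content": {"type": "string", "description": "What to remind the user about."},
                    "timestamp": {"type": "string", "description": "When to remind, in ISO 8601 format."},
                },
                "required": ["content", "timestamp"],
            }
        },
    }
}
```

The property names should match the function's parameter names exactly if the tool input is unpacked into keyword arguments.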

Adding Tools to the Conversation

The first step is to tell Claude that the new tools exist. In the run_conversation function, add the two new schemas to the tools array:

python
# Keyword argument passed to chat inside run_conversation
tools=[
    get_current_datetime_schema,
    add_duration_to_datetime_schema,
    set_reminder_schema,
]

The run_conversation cell passing the three schemas above to chat, then looping until the stop reason is not "tool_use".
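
The loop described in that caption can be sketched as follows. To keep it runnable offline, chat and run_tools are passed in as arguments and replaced with hypothetical fakes; the response keys parts and stop_reason are also assumptions rather than the notebook's exact names.

```python
def run_conversation(messages, chat, run_tools, tools):
    while True:
        response = chat(messages, tools=tools)
        # Record Claude's turn ("parts" and "stop_reason" are assumed keys).
        messages.append({"role": "assistant", "content": response["parts"]})
        if response["stop_reason"] != "tool_use":
            return messages  # Claude gave a final answer.
        # Run the requested tools and send the results back as a user turn.
        messages.append({"role": "user", "content": run_tools(response["parts"])})


# Hypothetical scripted replies: one tool request, then a final answer.
replies = iter([
    {"parts": [{"toolUse": {"name": "get_current_datetime"}}], "stop_reason": "tool_use"},
    {"parts": [{"text": "Done."}], "stop_reason": "end_turn"},
])


def fake_chat(messages, tools):
    return next(replies)


def fake_run_tools(parts):
    return [{"text": "placeholder tool result"}]


history = run_conversation(
    [{"role": "user", "content": [{"text": "What time is it?"}]}],
    fake_chat,
    fake_run_tools,
    tools=[],
)
print([m["role"] for m in history])  # ['user', 'assistant', 'user', 'assistant']
```

Nothing in the loop names a specific tool, which is why adding tools leaves it unchanged apart from the tools argument.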

Wiring Up the Tool Functions

Next, update the run_tool function so it can route the new tool names to their functions. Add two elif branches:

python
def run_tool(tool_name, tool_input):
    if tool_name == "get_current_datetime":
        return get_current_datetime(**tool_input)
    elif tool_name == "set_reminder":
        return set_reminder(**tool_input)
    elif tool_name == "add_duration_to_datetime":
        return add_duration_to_datetime(**tool_input)
    else:
        raise Exception(f"Unknown tool name: {tool_name}")

Notebook cell with the run_tool function shown above, followed by a run_tools function that collects toolUse parts.
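
One plausible shape for run_tools is sketched here. It assumes the Bedrock Converse message format (toolUse parts with toolUseId, name, and input, answered by toolResult parts), and the one-tool run_tool is a hypothetical stand-in so the example runs on its own.

```python
import json


# Hypothetical stand-in for the full run_tool router.
def run_tool(tool_name, tool_input):
    if tool_name == "set_reminder":
        return f"Reminder set: {tool_input['content']}"
    raise ValueError(f"Unknown tool name: {tool_name}")


def run_tools(parts):
    results = []
    # Skip text parts and keep only the tool requests.
    for request in (part["toolUse"] for part in parts if "toolUse" in part):
        try:
            output = run_tool(request["name"], request["input"])
            text, status = json.dumps(output), "success"
        except Exception as error:
            # Report the failure to Claude instead of crashing the loop.
            text, status = str(error), "error"
        results.append({
            "toolResult": {
                "toolUseId": request["toolUseId"],  # Links the result to its request.
                "content": [{"text": text}],
                "status": status,
            }
        })
    return results


results = run_tools([
    {"text": "I'll set that reminder."},
    {"toolUse": {"toolUseId": "t1", "name": "set_reminder", "input": {"content": "Doctor"}}},
    {"toolUse": {"toolUseId": "t2", "name": "missing_tool", "input": {}}},
])
print([r["toolResult"]["status"] for r in results])  # ['success', 'error']
```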

Testing the Complete System

With all three tools connected, you can test requests that need several tool calls in a row. For example, the prompt "Set a reminder to go to the doctor. The appointment is in 100 days" leads Claude through this sequence:

  1. Get today's date using get_current_datetime
  2. Add 100 days to that date using add_duration_to_datetime
  3. Create the reminder using set_reminder

Notebook output: Claude plans the steps, then prints the reminder "Go to the doctor appointment" for 2025-07-12T00:00:00.

Claude breaks the request into steps on its own and explains its plan before calling the tools, using the result of each call as input to the next. The output shows the complete workflow, including the calculated appointment date and confirmation that the reminder was set.
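
You can check the date arithmetic without calling the model. This small sketch replays the three steps directly; the start date of 2025-04-03 is an assumption, inferred by counting 100 days back from the reminder date in the notebook output.

```python
from datetime import datetime, timedelta

# Step 1: stand-in for get_current_datetime (assumed date, inferred from the output).
today = datetime(2025, 4, 3)

# Step 2: stand-in for add_duration_to_datetime with a duration of 100 days.
appointment = today + timedelta(days=100)

# Step 3: stand-in for set_reminder; the message wording is illustrative.
reminder = f"Go to the doctor appointment at {appointment.isoformat()}"
print(reminder)  # Go to the doctor appointment at 2025-07-12T00:00:00
```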

Key Takeaway

Once the tool use infrastructure is in place and a tool's function and schema are written, connecting it takes two steps: include the schema in your tools array, and add a branch for the tool name in your routing function. The initial setup might feel complex, but each additional tool follows the same short pattern.
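
If the list of tools keeps growing, one alternative to the lesson's if/elif chain is a dictionary-based registry that performs both steps in one call. This is a sketch of that swapped-in approach; register_tool, tool_schemas, tool_functions, and the trimmed-down tool and schema are hypothetical.

```python
from datetime import datetime

tool_schemas = []    # Would be passed to chat as the tools argument.
tool_functions = {}  # Maps each tool name to its Python function.


# Hypothetical helper: records the schema and the function together.
def register_tool(schema, function):
    tool_schemas.append(schema)
    tool_functions[schema["name"]] = function


def run_tool(tool_name, tool_input):
    if tool_name not in tool_functions:
        raise ValueError(f"Unknown tool name: {tool_name}")
    return tool_functions[tool_name](**tool_input)


# Simplified stand-in; date_format is an assumed parameter name.
def get_current_datetime(date_format="%Y-%m-%d"):
    return datetime.now().strftime(date_format)


# Schema trimmed to its name for brevity.
register_tool({"name": "get_current_datetime"}, get_current_datetime)
print(run_tool("get_current_datetime", {}))
```

Registering the schema and the function together makes it harder to advertise a tool to Claude and then forget to route it.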