Claude isn't just for writing code in your editor. It can also monitor your production applications and automatically fix errors as they occur. This creates a powerful automated debugging workflow that can catch and resolve issues before they impact your users.

[Figure: A path across five project stages, from onboarding through specs, tests and code to monitoring usage, then debugging errors.]

The Problem: Production-Only Errors

Few debugging scenarios are more frustrating than an application that works perfectly in development but fails in production. You test everything locally and deploy with confidence, only to discover that certain features don't work in the live environment.

Consider a simple chatbot application that works flawlessly during local testing. You can ask questions and generate spreadsheets with fake data, and everything responds as expected. But when you deploy the same code to AWS Amplify and run identical tests, spreadsheet generation fails silently: the request goes through, but no data appears.
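
One common way a failure becomes silent is a handler that logs the exception and still returns a successful response. The minimal sketch below illustrates that pattern. It is not the chatbot's actual code, and every name in it (generate_spreadsheet, working_model, failing_model) is hypothetical.

```python
import logging

logger = logging.getLogger("chatbot")


def working_model(prompt: str) -> list:
    """Hypothetical stand-in for the model call that succeeds locally."""
    return [["name", "city"], ["Ada", "London"]]


def failing_model(prompt: str) -> list:
    """Hypothetical stand-in for the model call that fails in production."""
    raise RuntimeError("model call rejected")


def generate_spreadsheet(prompt: str, call_model) -> dict:
    """Hypothetical request handler that hides failures from the caller."""
    try:
        rows = call_model(prompt)
    except RuntimeError as exc:
        # The only trace of the failure is this log entry.
        logger.error("spreadsheet generation failed: %s", exc)
        rows = []
    # The status is 200 either way, so the client just sees an empty result.
    return {"status": 200, "rows": rows}
```

Both paths return status 200, so in a setup like this the server logs are the only place the error shows up.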

Traditional Debugging Approach

Typically, you'd need to:

  • Hunt through CloudWatch logs to find error messages
  • Parse complex error details and stack traces
  • Manually debug why the code behaves differently in production
  • Fix the issue and redeploy

This process takes time, especially when the only clue is a cryptic message like "The provided model identifier is invalid" buried in pages of log output.
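
To show what the manual hunt involves, here is a minimal sketch that builds an AWS CLI command to search a log group for that exact phrase. It assumes the AWS CLI is installed and authenticated; the helper name, log group name, and start time are hypothetical placeholders.

```python
import shlex


def log_search_command(log_group: str, phrase: str, start_ms: int) -> list:
    """Hypothetical helper: build a CloudWatch Logs search for an exact phrase."""
    return [
        "aws", "logs", "filter-log-events",
        "--log-group-name", log_group,
        # The start time is given in milliseconds since the Unix epoch.
        "--start-time", str(start_ms),
        # Double quotes make the filter match the words as one phrase.
        "--filter-pattern", f'"{phrase}"',
        # Keep only the message text of each matching event.
        "--query", "events[].message",
        "--output", "text",
    ]


command = log_search_command(
    "/example/chatbot",  # hypothetical log group name
    "The provided model identifier is invalid",
    1_700_000_000_000,  # hypothetical start time
)
print(shlex.join(command))
```

The catch is that you have to know what phrase to search for, and with a silent failure you usually don't until you have read through the logs.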

Automated Error Detection and Fixing

Instead of debugging by hand, you can create a GitHub Action that runs once a day to monitor your production environment. The workflow delegates log analysis and fixes to Claude and leaves the final review to you.

[Figure: Claude asks CloudWatch "What errors have occurred in the last 24 hours?" and gets back "List of errors"; GitHub is unused.]

Here's how the automated workflow operates:

  1. Setup: The GitHub Action checks out your repository, installs dependencies, and sets up Claude
  2. Log Analysis: The workflow uses the AWS CLI to fetch CloudWatch logs from the last 24 hours
  3. Error Processing: Claude analyzes the logs, removes duplicates, and identifies unique errors
  4. Fix Implementation: Claude attempts to fix each error by modifying the relevant code
  5. Pull Request Creation: The workflow commits the fixes and opens a pull request for review
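
Steps 2 through 5 can be sketched as a script that the Action runs after setup. This is one possible shape, not the lesson's actual workflow. It assumes step 1 has already installed and authenticated the aws, claude, git, and gh command-line tools and configured a git identity. The function names, the ERROR filter, the prompt, the allowed tools, and the commit text are all illustrative.

```python
import json
import subprocess
import time


def run(cmd: list) -> str:
    """Run a command, raise on failure, and return its standard output."""
    return subprocess.run(cmd, check=True, capture_output=True, text=True).stdout


def daily_debug(log_group: str, branch: str, runner=run) -> bool:
    """Hypothetical driver; returns True if it opened a pull request."""
    # Step 2: fetch events from the last 24 hours (assumes errors contain "ERROR").
    start_ms = int((time.time() - 24 * 60 * 60) * 1000)
    raw = runner([
        "aws", "logs", "filter-log-events",
        "--log-group-name", log_group,
        "--start-time", str(start_ms),
        "--filter-pattern", "ERROR",
        "--output", "json",
    ])
    messages = [event["message"] for event in json.loads(raw)["events"]]
    if not messages:
        return False

    # Steps 3 and 4: drop exact repeats, then let Claude group the rest and edit code.
    unique = list(dict.fromkeys(messages))
    prompt = (
        "Group these production errors by root cause and fix each one:\n"
        + "\n".join(unique)
    )
    runner(["git", "checkout", "-b", branch])
    # Non-interactive mode, with the Read and Edit tools allowed.
    summary = runner(["claude", "-p", prompt, "--allowedTools", "Read,Edit"])

    # Step 5: open a pull request only if files actually changed.
    if not runner(["git", "status", "--porcelain"]).strip():
        return False
    runner(["git", "add", "-A"])
    runner(["git", "commit", "-m", "Fix production errors from daily log scan"])
    runner(["git", "push", "origin", branch])
    runner([
        "gh", "pr", "create",
        "--head", branch,
        "--title", "Automated fixes for production errors",
        "--body", summary,
    ])
    return True
```

The two early returns keep quiet days from producing empty pull requests, and passing the runner in as a parameter lets you test the logic without touching AWS or GitHub.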

Real-World Example

In the chatbot example, Claude discovered that the production environment was using an invalid model identifier. The model ID contained a typo, and because only the production configuration referenced that ID, local testing never triggered the error.

Claude found the correct model ID format and updated the configuration file. The fix was then committed with a clear explanation of what went wrong and how it was resolved.
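
The sketch below recreates the shape of this bug: a per-environment setting in which only the production entry is misspelled. It compares every entry against a list of known IDs and suggests the closest match using string similarity, which is a stand-in technique and not how Claude found the fix. The IDs, the configuration layout, and the function name are hypothetical.

```python
import difflib

# Hypothetical model IDs, not real identifiers from any provider.
KNOWN_IDS = ["example.model-a-v1:0", "example.model-b-v1:0"]

# Hypothetical configuration; only the production entry has the typo ("modle").
MODEL_CONFIG = {
    "development": "example.model-a-v1:0",
    "production": "example.modle-a-v1:0",
}


def find_invalid_ids(config: dict, known_ids: list) -> dict:
    """Map each environment with an unknown ID to the closest known ID, or None."""
    problems = {}
    for env, model_id in config.items():
        if model_id not in known_ids:
            matches = difflib.get_close_matches(model_id, known_ids, n=1)
            problems[env] = matches[0] if matches else None
    return problems


print(find_invalid_ids(MODEL_CONFIG, KNOWN_IDS))
```

Because the check walks every environment rather than only the active one, it flags the production typo even when run on a development machine.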

[Figure: A pull request with "Error", "Root Cause" and "Fix Implemented" sections giving the corrected model ID in lib/ai/providers.ts.]
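
If you want every automated pull request to follow that three-section layout, a small template can enforce it. This is a minimal sketch: the section titles come from the example, while the Fix class, the render_pr_body function, and the Markdown heading style are assumptions.

```python
from dataclasses import dataclass


@dataclass
class Fix:
    """Hypothetical record describing one resolved error."""
    error: str
    root_cause: str
    fix_implemented: str


def render_pr_body(fixes: list) -> str:
    """Render each fix as three Markdown sections, with a rule between fixes."""
    blocks = [
        f"## Error\n{fix.error}\n\n"
        f"## Root Cause\n{fix.root_cause}\n\n"
        f"## Fix Implemented\n{fix.fix_implemented}"
        for fix in fixes
    ]
    return "\n\n---\n\n".join(blocks)


example = Fix(
    error="The provided model identifier is invalid",
    root_cause="Typo in a model ID referenced only in production configuration",
    fix_implemented="Corrected the model ID in lib/ai/providers.ts",
)
print(render_pr_body([example]))
```

A fixed layout lets reviewers check each root cause against the diff without rereading the logs.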

Benefits of Automated Debugging

  • Proactive Monitoring: Catches errors before you know they exist
  • Time Savings: Cuts down on manual log hunting and debugging sessions
  • Clear Documentation: Explains the error, its root cause, and the change behind each fix
  • Review Process: Lets you verify fixes in a pull request before merging
  • Continuous Improvement: Runs daily to catch new issues as they arise

Implementation Considerations

When setting up automated debugging workflows:

  • Grant the workflow the AWS permissions it needs to read CloudWatch logs
  • Cap the number of errors processed per run so they fit within Claude's context window
  • Deduplicate similar errors so each one is handled once
  • Give the workflow write permissions on the repository so it can create pull requests
  • Consider running the workflow during off-peak hours
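
The deduplication and limit points can be handled together before any logs reach Claude. The sketch below is one simple approach under stated assumptions: it masks timestamps, UUIDs, and numbers so that repeats of the same error collapse into one group, then keeps only the most frequent groups. The function names, masking rules, and default limits are illustrative and would need tuning for your log format.

```python
import re
from collections import Counter

# Assumed volatile fields. Order matters: mask the specific patterns before bare numbers.
VOLATILE_PATTERNS = [
    (re.compile(r"\d{4}-\d{2}-\d{2}T[\d:.]+Z?"), "<time>"),
    (re.compile(r"[0-9a-f]{8}(?:-[0-9a-f]{4}){3}-[0-9a-f]{12}", re.IGNORECASE), "<id>"),
    (re.compile(r"\d+"), "<n>"),
]


def signature(message: str) -> str:
    """Hypothetical helper: reduce a log message to its stable parts."""
    for pattern, placeholder in VOLATILE_PATTERNS:
        message = pattern.sub(placeholder, message)
    return message.strip()


def select_errors(messages: list, max_errors: int = 5, max_chars: int = 2000) -> list:
    """Return (sample message, count) pairs for the most frequent error groups."""
    counts = Counter()
    samples = {}
    for message in messages:
        key = signature(message)
        counts[key] += 1
        # Keep the first raw message as the example for this group.
        samples.setdefault(key, message)
    # Both limits bound how much text ends up in the prompt.
    return [
        (samples[key][:max_chars], count)
        for key, count in counts.most_common(max_errors)
    ]
```

Masking every number is aggressive: it also merges errors that differ only by a status code, so drop that rule if such codes matter in your logs.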

This approach turns debugging from a reactive, manual chore into a proactive, automated routine, leaving you to review fixes rather than hunt for errors.