Claude can natively request multiple tool calls at the same time, but some model versions do so less often than you might like. You can greatly increase the chance that Claude makes multiple tool calls in a single message by implementing a batch tool.

Figure: Claude returns one assistant message with two ToolUse parts, both calling add_duration: one for March 12th + 50 days and one for March 12th + 100 days.

A single response from Claude can contain more than one tool use part. For example, if you ask "What is March 12th, 2025 + 50 days? Also, what is March 12th, 2025 + 100 days?", Claude could send back two separate tool use parts, one for each calculation. These operations are fully parallelizable because neither depends on the other's result.
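
To make this concrete, here is a minimal sketch of what such a response might look like and how you could handle it. The message shape assumes Anthropic Messages-style tool_use blocks, and the ids, the start and days parameters, and the body of add_duration are hypothetical.

```python
from datetime import date, timedelta


def add_duration(start, days):
    """Hypothetical tool body: add a number of days to an ISO date string."""
    return (date.fromisoformat(start) + timedelta(days=days)).isoformat()


# Assumed shape of one assistant message holding two tool use parts.
# The ids and input parameter names are made up for illustration.
assistant_content = [
    {"type": "tool_use", "id": "call_1", "name": "add_duration",
     "input": {"start": "2025-03-12", "days": 50}},
    {"type": "tool_use", "id": "call_2", "name": "add_duration",
     "input": {"start": "2025-03-12", "days": 100}},
]

# Each call reads only its own input, so the order they run in doesn't matter.
results = {
    part["id"]: add_duration(**part["input"])
    for part in assistant_content
    if part["type"] == "tool_use"
}
print(results)  # {'call_1': '2025-05-01', 'call_2': '2025-06-20'}
```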

However, Claude doesn't parallelize tool calls as often as you might expect. Instead of requesting both calls in one message, it often requests them one at a time, which is less efficient because each call then needs its own round trip to the model.
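
A rough way to see the cost is to count requests to the model. This sketch uses scripted replies in place of real API calls, and count_requests is a hypothetical helper that assumes a typical loop: keep calling the model until it stops asking for tools.

```python
def count_requests(scripted_replies):
    """Hypothetical helper: count model requests until a reply asks for no tools."""
    requests = 0
    for reply in scripted_replies:
        requests += 1  # every reply costs one round trip to the model
        if not any(part["type"] == "tool_use" for part in reply):
            break  # no tool requested, so this is the final answer
    return requests


# Simplified stand-ins for message parts (assumed shape, inputs omitted).
plus_50 = {"type": "tool_use", "name": "add_duration"}
plus_100 = {"type": "tool_use", "name": "add_duration"}
answer = {"type": "text"}

sequential = count_requests([[plus_50], [plus_100], [answer]])
parallel = count_requests([[plus_50, plus_100], [answer]])
print(sequential, parallel)  # 3 2
```

Under these assumptions, n independent tool calls take n + 1 requests when made one at a time, but only two when they arrive in a single message.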

How the Batch Tool Works

The batch tool is implemented like any other tool: you need a tool specification and a function that runs when Claude calls it. The key idea is to create one tool that invokes several other tools from a single call.

Here's the basic structure of the batch tool specification:

```json
{
  "name": "batch_tool",
  "description": "Invoke multiple other tool calls simultaneously",
  "input_schema": {
    "type": "object",
    "properties": {
      "invocations": {
        "type": "array",
        "description": "The tool calls to invoke",
        "items": {
          "type": "object",
          "properties": {
            "name": {
              "type": "string",
              "description": "The name of the tool to invoke"
            },
            "arguments": {
              "type": "string",
              "description": "The arguments to the tool, encoded as a JSON string"
            }
          },
          "required": ["name", "arguments"]
        }
      }
    },
    "required": ["invocations"]
  }
}
```

The tool takes a list of invocations, where each invocation contains the name of a tool to call and its arguments (encoded as a JSON string).
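
As an illustration, the input for the two date calculations could look like the sketch here. The start and days parameter names for add_duration are assumptions.

```python
import json

# One invocation per calculation; "start" and "days" are hypothetical parameters.
batch_input = {
    "invocations": [
        {
            "name": "add_duration",
            # The schema expects a string here, so the arguments are JSON-encoded.
            "arguments": json.dumps({"start": "2025-03-12", "days": days}),
        }
        for days in (50, 100)
    ]
}

first = batch_input["invocations"][0]
print(first["arguments"])  # {"start": "2025-03-12", "days": 50}

# The handler has to decode the string before it can use the values.
decoded = json.loads(first["arguments"])
print(decoded["days"])  # 50
```

One likely benefit of a string is that the batch schema stays generic: each tool has its own arguments, and a single string field can carry any of them.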

Implementation

The batch tool implementation has two parts: a new run_batch function and an extra case in your existing run_tool function.

The run_batch Function

```python
import json


def run_batch(tool_input):
    batch_output = []
    for invocation in tool_input["invocations"]:
        tool_name = invocation["name"]
        # Arguments arrive as a JSON string, so decode them into a dict
        args = json.loads(invocation["arguments"])

        # Dispatch through your existing run_tool function
        tool_output = run_tool(tool_name, args)
        batch_output.append({"tool_name": tool_name, "output": tool_output})

    return batch_output
```

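This function loops through the invocations, extracts each tool name, decodes its arguments, calls the tool through the existing run_tool function, and collects the results. The loop runs the tools one after another; the savings come from handling them all in a single exchange with Claude.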
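
If your tools are slow and I/O-bound (network or database calls, for example), you could swap the loop for a thread pool so the invocations overlap. This is an optional variation rather than part of the original design: run_batch_concurrent, run_one, and the stub run_tool are hypothetical, and it assumes your tools are safe to call from multiple threads.

```python
import json
from concurrent.futures import ThreadPoolExecutor


def run_tool(tool_name, tool_input):
    """Hypothetical stub standing in for your real dispatcher."""
    if tool_name == "echo":
        return tool_input["text"]
    raise ValueError(f"Unknown tool: {tool_name}")


def run_one(invocation):
    """Hypothetical helper: run one invocation and capture any failure."""
    tool_name = invocation["name"]
    try:
        args = json.loads(invocation["arguments"])
        return {"tool_name": tool_name, "output": run_tool(tool_name, args)}
    except Exception as exc:
        # Report the error for this call so the other results are still returned.
        return {"tool_name": tool_name, "error": str(exc)}


def run_batch_concurrent(tool_input):
    # Assumes tools are thread-safe. map() yields results in input order.
    with ThreadPoolExecutor() as pool:
        return list(pool.map(run_one, tool_input["invocations"]))


output = run_batch_concurrent({"invocations": [
    {"name": "echo", "arguments": json.dumps({"text": "hello"})},
    {"name": "missing", "arguments": "{}"},
]})
print(output)
```

Catching errors per invocation means one bad call doesn't discard the results of the rest of the batch.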

Adding to run_tool

You also need to add a case to your main run_tool function:

```python
# Add this branch to the existing if/elif chain inside run_tool
elif tool_name == "batch_tool":
    return run_batch(tool_input)
```

Unlike with other tools, you pass tool_input directly instead of unpacking it with the double-splat operator (**), because run_batch takes the whole input dictionary as one argument and reads the invocations key itself.
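
Putting the pieces together, a complete dispatcher might look like this minimal sketch. The add_duration signature and body, and the error raised for unknown tools, are assumptions for illustration.

```python
import json
from datetime import date, timedelta


def add_duration(start, days):
    """Hypothetical tool body: add a number of days to an ISO date string."""
    return (date.fromisoformat(start) + timedelta(days=days)).isoformat()


def run_batch(tool_input):
    batch_output = []
    for invocation in tool_input["invocations"]:
        args = json.loads(invocation["arguments"])
        output = run_tool(invocation["name"], args)
        batch_output.append({"tool_name": invocation["name"], "output": output})
    return batch_output


def run_tool(tool_name, tool_input):
    if tool_name == "add_duration":
        # Regular tool: unpack the dict into keyword arguments.
        return add_duration(**tool_input)
    elif tool_name == "batch_tool":
        # Batch tool: hand over the whole dict unchanged.
        return run_batch(tool_input)
    raise ValueError(f"Unknown tool: {tool_name}")  # assumed error handling


result = run_tool("batch_tool", {"invocations": [
    {"name": "add_duration",
     "arguments": json.dumps({"start": "2025-03-12", "days": days})}
    for days in (50, 100)
]})
print([item["output"] for item in result])  # ['2025-05-01', '2025-06-20']
```

Writing run_batch(**tool_input) here would raise a TypeError, since run_batch has no parameter named invocations.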

Results

Once you implement the batch tool and run the same date calculation query, the message log shows a single call to the batch tool instead of two separate tool calls. That call contains both date calculations as sub-invocations, so both are requested and answered in one round trip.
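
Because Claude made one tool call, you send back one tool result that holds every sub-result. This sketch assumes Anthropic Messages-style tool_result blocks; build_batch_result and the id are hypothetical.

```python
import json


def build_batch_result(tool_use_id, batch_output):
    """Hypothetical helper: wrap the batch output in a single tool result message."""
    return {
        "role": "user",
        "content": [{
            "type": "tool_result",
            # Must match the id of the batch_tool call Claude made.
            "tool_use_id": tool_use_id,
            # Serialize the list of sub-results into one string.
            "content": json.dumps(batch_output),
        }],
    }


# Output in the shape run_batch returns; the id below is made up.
batch_output = [
    {"tool_name": "add_duration", "output": "2025-05-01"},
    {"tool_name": "add_duration", "output": "2025-06-20"},
]
message = build_batch_result("call_batch_1", batch_output)
print(len(message["content"]))  # 1
```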

The batch tool is most useful when you have several independent operations that can be requested together. By "tricking" Claude into this pattern, you cut the number of round trips and make your tool-calling workflows more efficient.