The first line of your prompt is the most important part of your request. It sets the stage for everything that follows, and getting it right can dramatically improve your results.

Being Clear and Direct

When writing that first line, focus on two principles: clarity and directness. Use simple language that leaves no ambiguity about what you want Claude to do.

[Figure: Side-by-side rules for clear prompts and direct prompts, each with a weak prompt and a better one, described below.]

Clear Communication

Being "clear" means:

  • Using simple language that anyone can understand
  • Stating exactly what you want without beating around the bush
  • Leading with a straightforward statement of Claude's task

Instead of writing something vague like "I need to know about those things people put on their roofs that use sun - those solar panel things, I think they're called," state the task plainly: "Write three paragraphs about how solar panels work."
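If you build prompts in code, one way to make sure the task always comes first is to keep it separate from any background detail. Here is a minimal sketch: the build_user_message helper and the audience sentence are hypothetical, and the result is a user message whose content is a list holding one text part.

```python
def build_user_message(task: str, context: str = "") -> dict:
    """Hypothetical helper: place the task on the first line, context after it."""
    content = task.strip()
    if context.strip():
        # A blank line separates the task from the supporting detail.
        content += "\n\n" + context.strip()
    # The message shape used with client.converse: content is a list of parts.
    return {"role": "user", "content": [{"text": content}]}


message = build_user_message(
    task="Write three paragraphs about how solar panels work.",
    # Hypothetical context, added only for illustration.
    context="The audience is homeowners with no engineering background.",
)

print(message["content"][0]["text"].splitlines()[0])
# Write three paragraphs about how solar panels work.
```

Background detail still has a place in the prompt; it just follows the task instead of burying it.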

Direct Instructions

Being "direct" is about how you structure your request:

  • Use instructions, not questions
  • Start with direct action verbs like "Write," "Create," or "Generate"

Rather than asking "I was reading about renewable energy and geothermal energy sounds neat. What countries use it?" try: "Identify three countries that use geothermal energy. Include generation stats for each."
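These two rules are mechanical enough to check automatically. The following is a rough sketch, assuming a small hand-picked verb list; the opens_directly function is hypothetical and only looks at the first line, so treat it as a quick lint rather than a measure of prompt quality.

```python
# Assumption: a short, illustrative verb list. Extend it for your own prompts.
ACTION_VERBS = {"write", "create", "generate", "identify"}


def opens_directly(prompt: str) -> bool:
    """Hypothetical check: first line starts with an action verb and is not a question."""
    lines = prompt.strip().splitlines()
    if not lines:
        return False
    first_line = lines[0].strip()
    # Drop surrounding punctuation so "Write:" still counts as "write".
    first_word = first_line.split()[0].strip(".,:;!?\"'").lower()
    return first_word in ACTION_VERBS and not first_line.endswith("?")


weak = (
    "I was reading about renewable energy and geothermal energy sounds neat. "
    "What countries use it?"
)
strong = (
    "Identify three countries that use geothermal energy. "
    "Include generation stats for each."
)

print(opens_directly(weak))    # False
print(opens_directly(strong))  # True
```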

Putting It Into Practice

Let's see this technique in action. We start with a weak prompt that simply asks "What should this person eat?" and apply the clear and direct approach.

The improved version becomes: "Generate a one-day meal plan for an athlete that meets their dietary restrictions."

This revision immediately tells Claude:

  • What action to take (generate)
  • What to create (a meal plan)
  • Which constraints apply (one day, for an athlete, meeting dietary restrictions)
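The action, the deliverable, and the constraints can be treated as slots in a template. A minimal sketch, assuming this particular sentence pattern fits your task; the build_task_line function and its parameter names are hypothetical.

```python
def build_task_line(
    action: str, deliverable: str, duration: str, audience: str, requirement: str
) -> str:
    """Hypothetical template: action first, then the deliverable with its constraints."""
    # Assumption: the article "a" reads correctly before the duration you pass in.
    return f"{action} a {duration} {deliverable} for {audience} that {requirement}."


task_line = build_task_line(
    action="Generate",                                # what action to take
    deliverable="meal plan",                          # what to create
    duration="one-day",                               # constraint: time span
    audience="an athlete",                            # constraint: who it is for
    requirement="meets their dietary restrictions",   # constraint: what it must satisfy
)

print(task_line)
# Generate a one-day meal plan for an athlete that meets their dietary restrictions.
```

Because every argument is required, leaving out a constraint raises an error instead of silently producing a vaguer prompt.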

Results Matter

This simple change can noticeably improve output quality. In our example, the evaluation score rose from 2.32 to 3.92, a gain of 1.60 points from restructuring the opening line alone.
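To run a similar before-and-after comparison yourself, score both prompts on the same test cases with the same grader. This is a sketch of that idea, not the evaluation used for the scores above: average_score, the stub model, the stub grader, and the test cases are all hypothetical placeholders, so the numbers it prints carry no meaning until you swap in a real model call and grader.

```python
from statistics import mean
from typing import Callable


def average_score(
    prompt: str,
    cases: list,
    run: Callable[[str, str], str],
    grade: Callable[[str, str], float],
) -> float:
    """Hypothetical harness: run the prompt on each case and average the grades."""
    return mean(grade(case, run(prompt, case)) for case in cases)


def stub_run(prompt: str, case: str) -> str:
    # Placeholder for a real model call: it just echoes its input.
    return f"{prompt}\n\n{case}"


def stub_grade(case: str, output: str) -> float:
    # Placeholder for a real grader: 1.0 if the text mentions a meal plan, else 0.0.
    return 1.0 if "meal plan" in output else 0.0


# Hypothetical test cases, shared by both prompts.
cases = ["Runner, vegetarian", "Swimmer, gluten-free"]

weak_score = average_score(
    "What should this person eat?", cases, stub_run, stub_grade
)
strong_score = average_score(
    "Generate a one-day meal plan for an athlete that meets their dietary restrictions.",
    cases, stub_run, stub_grade,
)

print(f"change in average score: {strong_score - weak_score:+.2f}")
```

Holding the cases and the grader fixed makes the prompt the only variable you changed between the two runs.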

The key takeaway is that Claude responds best when you treat it like a capable assistant who needs clear direction, not someone who should have to guess what you want. Start with a direct action verb, be specific about the task, and you'll see better results right away.