When working with Claude, one of the most effective ways to improve your results is to be specific about what you want. Instead of leaving the details to the model's interpretation, provide clear guidelines or steps that direct Claude toward the output you need.

[Figure: The same short story prompt labeled "Not Great" beside a "Better!" version that adds three numbered guidelines.]

Think about it this way: if you ask Claude to "write a short story about a character who discovers a hidden talent," the model could go in countless directions. It might write 200 words or 2,000 words. It could focus on one character or introduce five. The story structure could vary wildly.

But if you add specific guidelines, you narrow those choices, and the output matches your needs much more closely.

Two Types of Guidelines

There are two main approaches to being specific in your prompts, and you'll often see both used together in professional applications.

[Figure: The same short story prompt twice, once with a list of qualities the output should have and once with four steps to follow.]

Quality Guidelines

The first type lists qualities the output should have. These guidelines control attributes like:

  • Length constraints (keep under 1,000 words)
  • Structural requirements (include a clear action that reveals the character's talent)
  • Content specifications (include at least one supporting character)
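
The three guidelines above can be turned into a prompt with a few lines of Python. This is a minimal sketch: the helper names build_guideline_prompt and under_word_limit are hypothetical, and counting words by splitting on whitespace is an assumption.

```python
def build_guideline_prompt(task: str, guidelines: list[str]) -> str:
    """Hypothetical helper: append numbered quality guidelines to a task."""
    numbered = "\n".join(f"{i}. {g}" for i, g in enumerate(guidelines, start=1))
    return f"{task}\n\nGuidelines:\n{numbered}"


def under_word_limit(text: str, limit: int = 1000) -> bool:
    """Hypothetical helper: check the length guideline against a response."""
    # Assumption: a "word" is any whitespace-separated token.
    return len(text.split()) < limit


story_prompt = build_guideline_prompt(
    "Write a short story about a character who discovers a hidden talent.",
    [
        "Keep the story under 1,000 words",  # length constraint
        "Include a clear action that reveals the character's talent",  # structure
        "Include at least one supporting character",  # content
    ],
)
print(story_prompt)
```

Because quality guidelines describe the finished output, some of them (such as length) can be checked in code once the response comes back.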

Process Steps

The second type gives the model specific steps to follow, which encourages Claude to work through the problem systematically. For the short story prompt, the steps could be:

  1. Brainstorm 3 talents that would create dramatic tension
  2. Pick the most interesting talent
  3. Outline a pivotal scene that reveals the talent
  4. Brainstorm 3 supporting character types that could increase the impact of this discovery
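
One way to put these four steps into a prompt is sketched here. The helper name build_step_prompt, the "Follow these steps" line, and the closing instruction are assumptions added for illustration.

```python
def build_step_prompt(task: str, steps: list[str], final: str) -> str:
    """Hypothetical helper: list ordered steps, then name the deliverable."""
    numbered = "\n".join(f"{i}. {s}" for i, s in enumerate(steps, start=1))
    # Assumption: this lead-in wording is illustrative.
    return f"{task}\n\nFollow these steps:\n{numbered}\n\n{final}"


step_prompt = build_step_prompt(
    "Write a short story about a character who discovers a hidden talent.",
    [
        "Brainstorm 3 talents that would create dramatic tension",
        "Pick the most interesting talent",
        "Outline a pivotal scene that reveals the talent",
        "Brainstorm 3 supporting character types that could increase "
        "the impact of this discovery",
    ],
    # Assumption: a closing line that asks for the story itself.
    final="After completing the steps, write the story.",
)
print(step_prompt)
```

The steps are numbered because their order matters: Claude can't pick the most interesting talent until it has brainstormed some options.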

Quality guidelines control what the output looks like, while process steps control how Claude arrives at that output.

Real-World Testing

Let's look at how this works in practice. Here's a prompt for generating meal plans that incorporates specific guidelines:

Generate a one-day meal plan for an athlete that meets their dietary restrictions.

- Height: {prompt_inputs["height"]}
- Weight: {prompt_inputs["weight"]}
- Goal: {prompt_inputs["goal"]}
- Dietary restrictions: {prompt_inputs["restrictions"]}

Guidelines:
1. Include accurate daily calorie amount
2. Show protein, fat, and carb amounts
3. Specify when to eat each meal
4. Use only foods that fit restrictions
5. List all portion sizes in grams
6. Keep budget-friendly if mentioned
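
The curly-brace placeholders in this prompt match Python f-string syntax, so each one can be filled from a prompt_inputs dictionary. Here is a minimal sketch of that step; the function name meal_plan_prompt and the sample athlete values are hypothetical.

```python
def meal_plan_prompt(prompt_inputs: dict[str, str]) -> str:
    """Hypothetical wrapper: fill the meal plan template for one athlete."""
    return f"""Generate a one-day meal plan for an athlete that meets their dietary restrictions.

- Height: {prompt_inputs["height"]}
- Weight: {prompt_inputs["weight"]}
- Goal: {prompt_inputs["goal"]}
- Dietary restrictions: {prompt_inputs["restrictions"]}

Guidelines:
1. Include accurate daily calorie amount
2. Show protein, fat, and carb amounts
3. Specify when to eat each meal
4. Use only foods that fit restrictions
5. List all portion sizes in grams
6. Keep budget-friendly if mentioned"""


# Assumption: made-up sample values, for illustration only.
sample_inputs = {
    "height": "180 cm",
    "weight": "75 kg",
    "goal": "Build endurance",
    "restrictions": "Vegetarian",
}
print(meal_plan_prompt(sample_inputs))
```

The athlete's details change from one call to the next while the guidelines stay fixed, which lets you run the same prompt against many inputs.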

When tested against a baseline prompt without guidelines, this version raised the evaluation score from 3.92 to 7.86, just over double the baseline score.
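
A quick sketch of the arithmetic behind that comparison, using the two reported scores (the variable names are hypothetical):

```python
# Reported evaluation scores; variable names are illustrative.
baseline_score = 3.92
guideline_score = 7.86

gain = guideline_score - baseline_score   # absolute improvement in points
ratio = guideline_score / baseline_score  # new score relative to the baseline

print(f"+{gain:.2f} points, {ratio:.3f}x baseline")  # +3.94 points, 2.005x baseline
```

The ratio compares evaluation scores, so it depends on how the grader assigns them rather than measuring quality directly.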

The process steps version (telling Claude to calculate calories first, then work out macros, then plan meal timing, and so on) also improved substantially on the baseline, scoring 7.3.
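
A process steps prompt for the meal plan might look like the sketch below. It is not the exact prompt that scored 7.3: only the order of the first three steps (calories, macros, timing) comes from the description above, while the wording, the last step, the function name, and the sample values are assumptions.

```python
# Steps 1-3 follow the calories, macros, timing order; the wording is assumed.
MEAL_PLAN_STEPS = [
    "Calculate the athlete's daily calorie target",
    "Divide those calories into protein, fat, and carb amounts",
    "Plan when each meal should be eaten",
    "Choose foods that fit the dietary restrictions",  # assumed extra step
]


def meal_plan_step_prompt(prompt_inputs: dict[str, str]) -> str:
    """Hypothetical helper: same athlete details, but steps instead of guidelines."""
    steps = "\n".join(f"{i}. {s}" for i, s in enumerate(MEAL_PLAN_STEPS, start=1))
    return f"""Generate a one-day meal plan for an athlete that meets their dietary restrictions.

- Height: {prompt_inputs["height"]}
- Weight: {prompt_inputs["weight"]}
- Goal: {prompt_inputs["goal"]}
- Dietary restrictions: {prompt_inputs["restrictions"]}

Follow these steps:
{steps}"""


# Assumption: made-up sample values, for illustration only.
athlete = {
    "height": "165 cm",
    "weight": "60 kg",
    "goal": "Gain muscle",
    "restrictions": "No dairy",
}
print(meal_plan_step_prompt(athlete))
```

Calories come first because the macro amounts are a breakdown of that total.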

When to Provide Steps

Quality guidelines work well for most prompts, but consider adding process steps when the task involves:

  • Troubleshooting hard problems
  • Decision making
  • Critical thinking
  • Any situation where you want Claude to take a "wider" view before answering

[Figure: An example prompt asking for a one-page decision report on a sales team's 30% drop, with five numbered steps to follow.]

For example, if you ask Claude to analyze why a sales team's numbers dropped 30% last quarter, you can provide steps that walk it through several angles (market conditions, individual performance, organizational changes, and customer feedback) so it doesn't jump to the first obvious explanation.
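
A minimal sketch of that idea turns each angle into its own step and adds a length guideline, so the prompt uses both approaches together. The step wording, the final comparison step, and the name decision_report_prompt are assumptions, not the steps shown in the figure.

```python
def decision_report_prompt(question: str, angles: list[str]) -> str:
    """Hypothetical helper: one step per angle, then a step that compares them."""
    # Assumption: the step wording here is illustrative.
    steps = [f"Examine how {angle} may have contributed" for angle in angles]
    steps.append("Compare the possible causes before recommending a decision")
    numbered = "\n".join(f"{i}. {s}" for i, s in enumerate(steps, start=1))
    return (
        f"{question}\n\n"
        f"Follow these steps:\n{numbered}\n\n"  # process steps
        "Guidelines:\n1. Keep the report to one page"  # quality guideline
    )


report_prompt = decision_report_prompt(
    "Write a decision report on why the sales team's numbers dropped 30% last quarter.",
    [
        "market conditions",
        "individual performance",
        "organizational changes",
        "customer feedback",
    ],
)
print(report_prompt)
```

Placing the comparison last asks Claude to hold off on a conclusion until every angle has been covered.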

Being specific gets you more consistent, higher-quality results instead of leaving the outcome to chance. Whether you use quality guidelines, process steps, or both, you're giving Claude a clear framework to work within.