When building a RAG pipeline, you'll quickly discover that semantic search alone doesn't always return the best results. Some queries depend on exact keyword matches that semantic search can miss. The solution is to pair semantic search with lexical search, implemented here with a ranking algorithm called BM25.

The Problem with Semantic Search Alone

Let's say you're searching a document for a specific incident ID like "INC-2023-Q4-011". Even though this exact term appears multiple times in the relevant sections, semantic search might return sections that are similar in meaning but never mention the incident.

[Figure: We want the Cybersecurity and Software Engineering sections, but got Cybersecurity and Financial Analysis for this query.]

This happens because semantic search compares embeddings, which capture overall meaning rather than exact text, and an arbitrary identifier carries little meaning of its own. When you need precise keyword matching, you need a different approach.
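
To see what exact matching buys you, here is a minimal sketch using a plain substring check. The section names come from the example above, but the section text and the exact_matches helper are made up for illustration.

```python
# Hypothetical section text; only the section names come from the example.
sections = {
    "Cybersecurity": "The team contained INC-2023-Q4-011 and rotated credentials.",
    "Software Engineering": "A patch closed the defect behind INC-2023-Q4-011.",
    "Financial Analysis": "Q4 2023 costs rose after several incidents.",
}


def exact_matches(term, sections):
    """Return the names of sections whose text contains the term (case-insensitive)."""
    needle = term.lower()
    return [name for name, text in sections.items() if needle in text.lower()]


matches = exact_matches("INC-2023-Q4-011", sections)
print(matches)  # ['Cybersecurity', 'Software Engineering']
```

A check like this finds the right sections, but it only answers yes or no. It can't rank the matches, and a full question would rarely appear verbatim in the text.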

Hybrid Search Strategy

[Figure: The user question about INC-2023-Q4-011 runs through semantic and lexical search in parallel, then their results merge.]

The solution is to run both semantic and lexical searches in parallel, then merge the results. This gives you the best of both worlds:

  • Semantic search - Finds conceptually related content using embeddings
  • Lexical search - Finds exact keyword matches using classic text search
  • Merged results - Combines both approaches for better overall relevance
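
The overall flow can be sketched as follows. Both search functions are hypothetical stubs with hard-coded results standing in for real stores, and the merge is a simple round-robin interleave chosen for illustration; it is only one of several ways to combine two ranked lists.

```python
from concurrent.futures import ThreadPoolExecutor
from itertools import chain, zip_longest


def semantic_search(query, k):
    # Hypothetical stub: a real version would query a vector store.
    return ["Cybersecurity", "Financial Analysis"][:k]


def lexical_search(query, k):
    # Hypothetical stub: a real version would query a keyword index.
    return ["Software Engineering", "Cybersecurity"][:k]


def hybrid_search(query, k):
    # Submit both searches so they can run concurrently.
    with ThreadPoolExecutor(max_workers=2) as pool:
        semantic = pool.submit(semantic_search, query, k)
        lexical = pool.submit(lexical_search, query, k)
        ranked_lists = (semantic.result(), lexical.result())

    # Assumed merge rule: alternate between the lists, one rank at a time.
    interleaved = chain.from_iterable(zip_longest(*ranked_lists))
    # dict.fromkeys drops duplicates while keeping first-seen order.
    return list(dict.fromkeys(item for item in interleaved if item is not None))


merged = hybrid_search("What happened with INC-2023-Q4-011?", 2)
print(merged)  # ['Cybersecurity', 'Software Engineering', 'Financial Analysis']
```

With these stub results, the two sections you wanted land at the top even though semantic search returned only one of them.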

How BM25 Works

BM25 (Best Match 25) is a popular algorithm for lexical search in RAG pipelines. Here's how it processes a search query:

[Figure: BM25 on "a INC-2023-Q4-011": "a" has frequency 5 and low importance, "INC-2023-Q4-011" has frequency 1 and high importance.]

The algorithm follows these key steps:

  1. Tokenize the query - Break the user's question into individual terms
  2. Count term frequency - See how often each term appears across all documents
  3. Weight terms by rarity - Terms used less frequently get higher importance scores
  4. Score documents - Find text chunks that contain more instances of the higher-weighted terms
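
These steps can be written as a single scoring formula. This is one common form of BM25, and implementations differ slightly, especially in the IDF (inverse document frequency) term. The symbols are introduced here for illustration: Q is the query, D is a chunk, f(t, D) is how often term t appears in D, |D| is the chunk's length in tokens, avgdl is the average chunk length, N is the number of chunks, n(t) is the number of chunks containing t, and k_1 and b are tuning parameters.

```latex
\mathrm{score}(D, Q) = \sum_{t \in Q} \mathrm{IDF}(t) \cdot
  \frac{f(t, D)\,(k_1 + 1)}{f(t, D) + k_1 \left(1 - b + b \, \frac{|D|}{\mathrm{avgdl}}\right)}

\mathrm{IDF}(t) = \ln\left(\frac{N - n(t) + 0.5}{n(t) + 0.5} + 1\right)
```

The IDF factor is the rarity weight. The fraction grows with f(t, D) but levels off toward k_1 + 1, so the tenth mention of a term adds less than the first, and b controls how strongly long chunks are penalized.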

The key insight is that rare terms like "INC-2023-Q4-011" are much more important for search relevance than common words like "a" or "the".
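
A quick calculation shows how large that gap can be. This sketch uses one common variant of BM25's rarity weight (IDF) and assumes, purely for illustration, a collection of 5 chunks where the frequencies of 5 and 1 from the earlier example count the chunks containing each term.

```python
import math


def idf(total_chunks, chunks_with_term):
    """One common BM25 rarity weight; the + 1 keeps it positive."""
    return math.log(
        (total_chunks - chunks_with_term + 0.5) / (chunks_with_term + 0.5) + 1
    )


TOTAL_CHUNKS = 5  # Assumed collection size

common_weight = idf(TOTAL_CHUNKS, 5)  # "a" appears in every chunk
rare_weight = idf(TOTAL_CHUNKS, 1)    # the incident ID appears in one chunk

print(f"{common_weight:.3f}")  # 0.087
print(f"{rare_weight:.3f}")    # 1.386
```

Under these assumptions the incident ID carries roughly 16 times the weight of "a".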

Here's how to set up a BM25 search system:

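```python
# Assumes BM25Index is already defined and chunks is a list of text strings

# Create a BM25 store
store = BM25Index()

# Add each chunk to the store as a document
for chunk in chunks:
    store.add_document({"content": chunk})

# Search the store for the top 3 matches
results = store.search("What happened with INC-2023-Q4-011?", 3)
```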

The BM25 implementation exposes an API similar to your vector store's, with add_document() and search() methods. This consistency makes it easy to index the same chunks in both systems and query them side by side.
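
The internals of BM25Index aren't shown above, so here is a minimal sketch of what a class with that interface could look like. Only the class name, the two method names, and the "content" key come from the snippet; the tokenizer, the k1 and b defaults, and the sample chunks are all assumptions.

```python
import math
import re
from collections import Counter


def tokenize(text):
    # Assumed tokenizer: lowercase, keeping hyphenated IDs as a single token.
    return re.findall(r"[a-z0-9]+(?:-[a-z0-9]+)*", text.lower())


class BM25Index:
    """Illustrative BM25 index, not a reference implementation."""

    def __init__(self, k1=1.5, b=0.75):  # Assumed default parameters
        self.k1 = k1
        self.b = b
        self.documents = []
        self.term_counts = []      # Per-document term frequencies
        self.lengths = []          # Per-document token counts
        self.doc_freq = Counter()  # Number of documents containing each term

    def add_document(self, document):
        tokens = tokenize(document["content"])
        self.documents.append(document)
        self.term_counts.append(Counter(tokens))
        self.lengths.append(len(tokens))
        self.doc_freq.update(set(tokens))

    def search(self, query, k=1):
        total = len(self.documents)
        if total == 0:
            return []
        avg_length = sum(self.lengths) / total
        terms = tokenize(query)

        scored = []
        for doc, counts, length in zip(self.documents, self.term_counts, self.lengths):
            score = 0.0
            for term in terms:
                tf = counts[term]
                if tf == 0:
                    continue
                df = self.doc_freq[term]
                # Rarer terms get a larger weight.
                idf = math.log((total - df + 0.5) / (df + 0.5) + 1)
                # Longer-than-average documents get a larger denominator.
                norm = self.k1 * (1 - self.b + self.b * length / avg_length)
                score += idf * tf * (self.k1 + 1) / (tf + norm)
            if score > 0:
                scored.append((doc, score))

        # Highest score first; documents sharing no terms are left out.
        scored.sort(key=lambda pair: pair[1], reverse=True)
        return [doc for doc, _ in scored[:k]]


# Hypothetical chunks
chunks = [
    "Cybersecurity: INC-2023-Q4-011 was contained within a day.",
    "Software Engineering: a patch for INC-2023-Q4-011 shipped, closing INC-2023-Q4-011.",
    "Financial Analysis: Q4 2023 revenue grew.",
]

store = BM25Index()
for chunk in chunks:
    store.add_document({"content": chunk})

results = store.search("What happened with INC-2023-Q4-011?", 3)
for doc in results:
    print(doc["content"])
```

The tokenizer matters here. If it split on hyphens, the ID would break into pieces like "2023" and "q4", and the Financial Analysis chunk would start matching too.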

Better Search Results

When you take the query that failed with semantic search alone and run it through BM25, you get much better results. Because the incident ID is rare, it dominates the score, so sections containing the exact ID rank above sections that are semantically related but never mention it.

The search results now surface the Software Engineering and Cybersecurity sections, which actually discuss the incident, rather than unrelated content like Financial Analysis.
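
One way to put a number on the improvement is precision at k: the share of the top k results that are sections you wanted. This is a small sketch using the section names from this example; the metric choice, the precision_at_k helper, k = 2, and the order within each list are assumptions.

```python
def precision_at_k(results, relevant, k):
    """Hypothetical helper: fraction of the top k results that are relevant."""
    return sum(1 for name in results[:k] if name in relevant) / k


relevant = {"Cybersecurity", "Software Engineering"}

# The order within each list is assumed.
semantic_results = ["Cybersecurity", "Financial Analysis"]
bm25_results = ["Software Engineering", "Cybersecurity"]

semantic_precision = precision_at_k(semantic_results, relevant, 2)
bm25_precision = precision_at_k(bm25_results, relevant, 2)

print(semantic_precision)  # 0.5
print(bm25_precision)      # 1.0
```

A single query only shows how each method handles exact identifiers; a query phrased around concepts rather than keywords could easily favor semantic search.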

Next Steps

Now that you have both semantic and lexical search systems working independently, the next step is to merge their results. This hybrid approach will give you the semantic understanding of embeddings combined with the precision of keyword matching, creating a more robust search experience for your RAG pipeline.