Download earth.zip from the Downloads section at the end of this lesson, unzip it, and put earth.pdf in the same folder as your code. The PDF is an excerpt from the Wikipedia article Earth, by Wikipedia contributors, shared under CC BY-SA 4.0.

One of the biggest challenges when working with PDFs in Claude is trust. Users often have to take it on faith that the model is interpreting the document correctly. Claude's citations feature addresses this problem by showing where in your source documents each piece of information comes from.

Enabling Citations

To enable citations for a PDF, add a single field to the document configuration:

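```python
# add_user_message and chat are helper functions defined outside this snippet.

# Read the PDF as raw bytes so it can be sent inline with the request
with open("./earth.pdf", "rb") as f:
    file_bytes = f.read()

messages = []

add_user_message(
    messages,
    [
        {
            "document": {
                "format": "pdf",
                "name": "earth",
                "source": {"bytes": file_bytes},
                # Ask Claude to include citation data for this document
                "citations": {"enabled": True},
            }
        },
        {"text": "How were Earth's atmosphere and oceans formed?"},
    ],
)

response = chat(messages)
```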

The key addition is "citations": {"enabled": True} in the document dictionary. This tells Claude to track where it finds information and include citation data in its response.
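The snippet above relies on add_user_message and chat, which this lesson does not define. Here is a minimal sketch of what they could look like, assuming the request goes through the Amazon Bedrock Converse API (the document, format, and source fields above appear to follow that shape). The make_chat factory and its client and model_id parameters are hypothetical names introduced for illustration, and your own chat helper may return a different structure.

```python
def add_user_message(messages, content):
    """Append a user turn whose content is a list of parts (document, text, ...)."""
    messages.append({"role": "user", "content": content})


def make_chat(client, model_id):
    """Hypothetical factory that binds a client and model ID to a chat function."""

    def chat(messages):
        # Assumption: client exposes a Bedrock-style converse(modelId, messages) call
        response = client.converse(modelId=model_id, messages=messages)
        # Return every content part, not just the text, so citation data is kept
        return response["output"]["message"]["content"]

    return chat
```

With boto3 installed and AWS credentials configured, you could create the helper with chat = make_chat(boto3.client("bedrock-runtime"), model_id), where model_id is a Claude model you have access to. The detail that matters is the return value: a helper that keeps only the first text part would silently drop the citations.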

Understanding Citation Responses

When citations are enabled, the structure of Claude's response changes. Instead of text alone, the response contains two kinds of parts:

  • Text parts - The regular response content you're familiar with
  • Citations content parts - New structured data that maps statements back to source locations

Each citations content part records where Claude found supporting evidence for a cited statement: the source document, the page numbers, and the exact passage it drew on.
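To see how the two kinds of parts fit together, here is a rough sketch that walks a list of response parts and pairs each piece of text with its sources. The field names (citationsContent, content, citations, title, sourceContent, location, documentPage, start) are assumptions based on the Amazon Bedrock Converse response shape, so print a real response and confirm them first. The split_parts helper is hypothetical, and the sample data is placeholder text, not real model output.

```python
def split_parts(parts):
    """Hypothetical helper: return (text, sources) pairs in response order."""
    segments = []
    for part in parts:
        if "text" in part:
            # Regular text part: no sources attached
            segments.append((part["text"], []))
        elif "citationsContent" in part:
            # Assumption: field names below follow the Bedrock Converse shape
            block = part["citationsContent"]
            text = "".join(c.get("text", "") for c in block.get("content", []))
            sources = []
            for citation in block.get("citations", []):
                page = citation.get("location", {}).get("documentPage", {})
                quote = "".join(
                    s.get("text", "") for s in citation.get("sourceContent", [])
                )
                sources.append(
                    {
                        "document": citation.get("title"),
                        "page": page.get("start"),  # first cited page, if present
                        "quote": quote,
                    }
                )
            segments.append((text, sources))
    return segments


# Placeholder data for illustration only, not a real response
sample_parts = [
    {"text": "According to the document:"},
    {
        "citationsContent": {
            "content": [{"text": "Example claim."}],
            "citations": [
                {
                    "title": "earth",
                    "sourceContent": [{"text": "Example source passage."}],
                    "location": {"documentPage": {"documentIndex": 0, "start": 2}},
                }
            ],
        }
    },
]

for text, sources in split_parts(sample_parts):
    print(text)
    for source in sources:
        print(f'    [{source["document"]}, p. {source["page"]}] {source["quote"]}')
```

Keeping the parts in order lets you rebuild the full answer while still knowing which sentences carry a citation and which do not.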

Why Citations Matter

Citations provide several key benefits for PDF-based applications:

  • Verification - Users can check Claude's work by going back to the source
  • Confidence - Knowing where information comes from builds trust in AI responses
  • Transparency - The AI's reasoning process becomes visible and auditable
  • Accuracy - Citations encourage more careful information extraction
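Part of the verification step can be automated. This minimal sketch checks whether a cited passage actually appears on the page it points to. It assumes you have already extracted the text of each PDF page into a list with a tool of your choice, and that cited page numbers start at 1. The normalize and quote_on_page helpers are hypothetical, and the page text is a placeholder.

```python
def normalize(text):
    """Collapse whitespace and lowercase, since PDF extraction often adds line breaks."""
    return " ".join(text.split()).lower()


def quote_on_page(quote, page, pages):
    """Hypothetical check: does the quote appear in the text of the cited page?"""
    # Assumption: page numbers are 1-based
    if not 1 <= page <= len(pages):
        return False
    needle = normalize(quote)
    # Treat an empty quote as unverified rather than as a trivial match
    return bool(needle) and needle in normalize(pages[page - 1])


# Placeholder page text for illustration only
pages = ["First page text.", "An example\nsource passage on page two."]

print(quote_on_page("example source passage", 2, pages))  # True
print(quote_on_page("example source passage", 1, pages))  # False
```

A match only shows that the passage exists on that page; a reader still has to judge whether it supports the claim. A miss is worth a manual look, since it can also come from a passage that spans pages or from differences in text extraction.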

This feature is particularly valuable in professional, academic, or research contexts where accuracy and source attribution are critical. With citations enabled, you no longer have to treat Claude as a black box: it becomes a research assistant that shows its sources.

Downloads

  • Sample PDF (earth.zip)

    Contains earth.pdf, four pages from the Wikipedia article Earth (CC BY-SA 4.0).
