Claude Code does more than write code: it's designed to be your coding partner across the entire project lifecycle, from initial setup through deployment and maintenance.

Figure: Five project stages (Discover, Design, Build, Deploy, and Support and Scale), each with three Claude Code tasks.

The /init Command

When you start working in a project, run the /init command first. Claude Code scans your codebase, noting its structure, dependencies, commands, and coding patterns. It summarizes these findings in a CLAUDE.md file that Claude automatically reads in future conversations.

Figure: Claude Code in a VS Code terminal with "/init" typed, showing the hint "Initialize a new CLAUDE.md file with codebase documentation".
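To get a feel for the kind of information a CLAUDE.md file holds, here is a toy sketch of a scan-and-summarize step. It is not how /init works internally: the draft_claude_md helper, the section headings, the requirements.txt file, and the pytest command are all assumptions made for illustration.

```python
import tempfile
from pathlib import Path


def draft_claude_md(root: Path) -> str:
    """Hypothetical helper: build a CLAUDE.md draft from a simple scan."""
    # Structure: list every Python file relative to the project root.
    files = sorted(p.relative_to(root).as_posix() for p in root.rglob("*.py"))
    lines = ["# Project structure", *[f"- {name}" for name in files]]

    # Dependencies: assumes they are listed in requirements.txt.
    requirements = root / "requirements.txt"
    if requirements.is_file():
        stripped = (line.strip() for line in requirements.read_text().splitlines())
        deps = [d for d in stripped if d and not d.startswith("#")]
        lines += ["", "# Dependencies", *[f"- {d}" for d in deps]]

    # Commands: assumes a tests/ folder means the project uses pytest.
    if (root / "tests").is_dir():
        lines += ["", "# Commands", "- Run tests: pytest"]
    return "\n".join(lines) + "\n"


# Build a throwaway project and summarize it.
with tempfile.TemporaryDirectory() as tmp:
    root = Path(tmp)
    for name in ("main.py", "tools/document.py", "tests/test_document.py"):
        path = root / name
        path.parent.mkdir(parents=True, exist_ok=True)
        path.touch()
    (root / "requirements.txt").write_text("pytest\n")
    draft = draft_claude_md(root)

print(draft)
```

This sketch only looks at file names and one dependency list. Noting coding patterns requires reading the code itself, which the sketch does not attempt.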

You can have multiple CLAUDE.md files for different scopes:

  • Project - checked into git and shared with the other engineers on the project
  • Local - not checked into git; your personal notes to Claude for this project
  • User - applied across all of your projects
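The three scopes can be pictured as three files in different locations. This is a minimal sketch, assuming the project file is CLAUDE.md in the project root, the local file is CLAUDE.local.md beside it, and the user file is .claude/CLAUDE.md in your home directory. Check those paths against your version's documentation. The load_scopes helper is hypothetical and is not Claude Code's loading logic.

```python
import tempfile
from pathlib import Path


def load_scopes(project: Path, home: Path) -> dict[str, str]:
    """Hypothetical helper: read whichever scope files exist."""
    # Assumed locations for each scope.
    locations = {
        "User": home / ".claude" / "CLAUDE.md",
        "Project": project / "CLAUDE.md",
        "Local": project / "CLAUDE.local.md",
    }
    # Missing files are skipped, so each scope is optional here.
    return {
        scope: path.read_text()
        for scope, path in locations.items()
        if path.is_file()
    }


with tempfile.TemporaryDirectory() as tmp:
    home, project = Path(tmp, "home"), Path(tmp, "project")
    (home / ".claude").mkdir(parents=True)
    project.mkdir()
    (home / ".claude" / "CLAUDE.md").write_text("Keep answers short.")
    (project / "CLAUDE.md").write_text("Put new tools in tools/.")
    scopes = load_scopes(project, home)  # no local file was created

print(list(scopes))  # ['User', 'Project']
```

Because the local file lives inside the repository, it is worth confirming that git ignores it (for example, through .gitignore).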

When you run /init, you can include extra instructions about the areas you want Claude to focus on. You can also use the # shortcut to append quick notes to your CLAUDE.md file.
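The effect of the # shortcut can be approximated as shown in this sketch. A message that starts with # is appended to the file as a note. The append_note helper is hypothetical.

```python
import tempfile
from pathlib import Path


def append_note(memory_file: Path, message: str) -> bool:
    """Hypothetical helper: save messages that start with '#' as notes."""
    if not message.startswith("#"):
        return False  # an ordinary prompt, nothing to save
    note = message[1:].strip()
    existing = memory_file.read_text() if memory_file.exists() else ""
    # Make sure the new note starts on its own line.
    if existing and not existing.endswith("\n"):
        existing += "\n"
    memory_file.write_text(f"{existing}{note}\n")
    return True


with tempfile.TemporaryDirectory() as tmp:
    memory = Path(tmp, "CLAUDE.md")
    memory.write_text("# Notes")
    saved = append_note(memory, "# Always add type hints")
    skipped = append_note(memory, "Read main.py")
    contents = memory.read_text()

print(contents)
```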

Common Workflows

Claude works best as an effort multiplier: the more context and structure you provide, the better the results you'll get. Here are two effective approaches:

Figure: Three-stage arrow showing the planning-first workflow described below: feed context, plan a solution, then implement it.

Planning-First Workflow

This three-step approach works well for complex features:

  1. Feed context into Claude - Find files relevant to your feature and ask Claude to read them
  2. Tell Claude to plan a solution - Describe what you want built, but specifically ask Claude not to write code yet
  3. Ask Claude to implement the solution - Once you have a solid plan, Claude can write code based on the context and planning it already completed

For example, when building a document conversion tool, you might first ask Claude to read the existing tools and helper functions, then ask it to plan the implementation steps, and only then ask it to write the code.
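The three steps can be written out as three prompts sent to the same conversation. This sketch only builds and prints the commands. The prompt wording and the build_commands helper are illustrative, and it assumes your version of the claude CLI accepts -p for a non-interactive prompt and -c to continue the most recent conversation (claude --help will confirm).

```python
import shlex

# Illustrative prompts, one per step of the planning-first workflow.
STEPS = [
    "Read main.py and tools/document.py.",
    "Plan a document conversion tool. Do not write any code yet.",
    "Implement the plan.",
]


def build_commands(prompts: list[str]) -> list[list[str]]:
    """Hypothetical helper: turn prompts into CLI argument lists."""
    commands = []
    for index, prompt in enumerate(prompts):
        # Assumed flags: -c keeps later steps in the first step's conversation,
        # so the plan and the code build on the files Claude already read.
        resume = ["-c"] if index > 0 else []
        commands.append(["claude", *resume, "-p", prompt])
    return commands


commands = build_commands(STEPS)
for command in commands:
    print(shlex.join(command))
```

In practice you would likely type these prompts in an interactive session, so you can review and correct the plan before asking for code.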

Test-Driven Development Workflow

Figure: Claude Code terminal showing changes to main.py, tools/document.py, and tests/test_document.py stashed, then "/clear" typed.

This approach requires more upfront effort, but it makes Claude far more effective because the tests give it a concrete target to check its work against:

  1. Feed context into Claude - Share relevant files for your feature
  2. Ask Claude to think of test cases - Tell Claude specifically not to write any code yet
  3. Ask Claude to implement those tests - Select only the tests that look relevant to your feature
  4. Ask Claude to write code that passes the tests - Claude will iterate on a solution until the tests pass

Because the test cases are chosen before any code exists, this workflow helps make your code robust and covers edge cases you might not have considered initially.
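Steps 3 and 4 might produce something like this minimal sketch for one small piece of a document conversion tool. The detect_format function, the two supported formats, and the choice of unittest are all assumptions made for illustration.

```python
import unittest
from pathlib import PurePath


# Step 3: the selected test cases, written before the implementation.
class DetectFormatTests(unittest.TestCase):
    def test_pdf(self):
        self.assertEqual(detect_format("report.pdf"), "pdf")

    def test_uppercase_extension(self):
        self.assertEqual(detect_format("NOTES.DOCX"), "docx")

    def test_unsupported_extension(self):
        with self.assertRaises(ValueError):
            detect_format("image.png")

    def test_missing_extension(self):
        with self.assertRaises(ValueError):
            detect_format("README")


# Step 4: code written to make those tests pass.
def detect_format(path: str) -> str:
    """Hypothetical helper: return the document format for a file path."""
    suffix = PurePath(path).suffix.lower().lstrip(".")
    # Assumption: the tool supports only PDF and DOCX input.
    if suffix not in {"pdf", "docx"}:
        raise ValueError(f"unsupported document type: {path}")
    return suffix


suite = unittest.defaultTestLoader.loadTestsFromTestCase(DetectFormatTests)
result = unittest.TextTestRunner().run(suite)
```

The uppercase and missing-extension tests are the kind of edge case that is easy to overlook when you write the implementation first.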

Practical Tips

Claude can handle routine development tasks beyond writing code. You can ask it to:

  • Set up project environments and install dependencies
  • Stage and commit changes with descriptive commit messages
  • Run test suites and interpret results

You can also run /clear yourself to clear the conversation history and reset the context.
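A request such as "run the tests and commit if they pass" boils down to a few ordinary commands. The sketch below spells out that sequence, assuming a git repository tested with pytest. The commit_if_tests_pass helper and the commit message are hypothetical, and a fake runner stands in for the shell so nothing is actually committed.

```python
import subprocess
import sys
from typing import Callable


def run(command: list[str]) -> int:
    """Run a command and return its exit code."""
    return subprocess.run(command).returncode


def commit_if_tests_pass(
    message: str, runner: Callable[[list[str]], int] = run
) -> bool:
    """Hypothetical helper: stage and commit only after the tests pass."""
    # Assumption: the project is tested with pytest.
    if runner([sys.executable, "-m", "pytest"]) != 0:
        return False  # tests did not pass, leave the working tree alone
    for command in (["git", "add", "-A"], ["git", "commit", "-m", message]):
        if runner(command) != 0:
            raise RuntimeError(f"command failed: {command}")
    return True


calls = []


def fake_runner(command: list[str]) -> int:
    """Record the command and report success without running it."""
    calls.append(command)
    return 0


committed = commit_if_tests_pass("Add document conversion tool", fake_runner)
print(committed)  # True
```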

Remember that Claude Code reads your CLAUDE.md file automatically, so any coding standards, project-specific notes, or architectural decisions you document there will shape future conversations. The more of your project's patterns and requirements the file captures, the more effective Claude becomes.