Code-based grading adds a layer of validation to your prompt evaluations by checking whether the model's output follows the requested format and has valid syntax. It is especially useful when you ask a model to generate code, JSON, or regular expressions.

How Code Grading Works

The code grader evaluates two main criteria:

  • Format compliance - Does the output contain only the requested format (Python, JSON, or regex) without explanations?
  • Valid syntax - Can the output actually be parsed or compiled successfully?

Task following is left to the model grader, which checks that the response addresses the user's task and that the code is accurate.

The code grader uses a separate validation function for each format. Output that parses successfully gets a perfect score of 10; output that raises a parsing error gets 0. Format compliance is checked indirectly: explanatory text mixed into JSON or Python output usually makes parsing fail.

Setting Up Validation Functions

You'll need three helper functions to validate different output types:

python
import ast
import json
import re

def validate_json(text):
    try:
        json.loads(text.strip())
        return 10
    except json.JSONDecodeError:
        return 0

def validate_python(text):
    try:
        ast.parse(text.strip())
        return 10
    except SyntaxError:
        return 0

def validate_regex(text):
    try:
        re.compile(text.strip())
        return 10
    except re.error:
        return 0

These functions rely on parsers from Python's standard library. json.loads() parses JSON, ast.parse() builds an abstract syntax tree from Python source without running it, and re.compile() compiles a regular expression. Each raises an exception on invalid input, which the validator converts into a score of 0.
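It helps to know what a parse check can and cannot catch. The following is a small sketch that runs the same three parsers on a few made-up outputs; the helper score_parse and the sample strings are hypothetical and exist only for illustration.

```python
import ast
import json
import re

def score_parse(parser, error_type, text):
    # Hypothetical helper: 10 if the parser accepts the text, otherwise 0
    try:
        parser(text.strip())
        return 10
    except error_type:
        return 0

# Commentary around JSON or Python breaks parsing
chatty_json = score_parse(json.loads, json.JSONDecodeError, 'Here is the JSON: {"a": 1}')
chatty_python = score_parse(ast.parse, SyntaxError, "Here is the code: x = 1")

# Ordinary words are literal characters in a regex, so this still compiles
chatty_regex = score_parse(re.compile, re.error, r"Here is the regex: \d+")

# An unbalanced parenthesis is a real regex syntax error
broken_regex = score_parse(re.compile, re.error, r"(\d+")

# Valid syntax, even though running it would raise a NameError
buggy_python = score_parse(ast.parse, SyntaxError, "print(undefined_name)")

print(chatty_json, chatty_python, chatty_regex, broken_regex, buggy_python)
# prints: 0 0 10 0 10
```

A passing score therefore means "parses", not "correct": regex commentary and logic bugs can slip through, which is why the model grader is still needed.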

Adding Format Information to Test Cases

Your test dataset needs to specify the expected output format for each task. Update your dataset generation prompt to include a format field:

json
{
    "task": "Description of task",
    "format": "python"
}

Set the format field to "json", "python", or "regex", depending on the type of output the task expects.
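Because the dataset is itself model-generated, it may be worth checking the format field before grading. This is a minimal sketch, assuming the dataset is a JSON list of objects shaped like the example; find_bad_cases and the sample tasks are hypothetical.

```python
import json

ALLOWED_FORMATS = {"json", "python", "regex"}

def find_bad_cases(dataset):
    # Hypothetical helper: indexes of cases with a missing or unknown format
    return [
        index
        for index, case in enumerate(dataset)
        if case.get("format") not in ALLOWED_FORMATS
    ]

# Made-up dataset: case 1 has the wrong capitalization, case 2 has no format
dataset = json.loads("""[
    {"task": "Match a four-digit year", "format": "regex"},
    {"task": "Reverse a string", "format": "Python"},
    {"task": "Describe a user record"}
]""")

print(find_bad_cases(dataset))  # prints: [1, 2]
```

Catching these cases up front keeps a mislabeled task from being sent to the wrong validator and skewing the scores.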

Improving Your Prompt

To score better with the code grader, add explicit output instructions to your prompt:

* Respond only with Python, JSON, or a plain Regex
* Do not add any comments or commentary or explanation

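You can also pre-fill the assistant message with an opening code fence and use the closing fence as a stop sequence. The model then starts writing inside the code block, and generation ends before it can add any trailing commentary.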
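Here is a rough sketch of the pre-fill and stop sequence idea. The request shape (the messages and stop_sequences keys) is an assumption, so check your provider's documentation, including whether your model supports pre-filling at all. The helpers build_request and apply_stop are hypothetical, and apply_stop only simulates locally what the API would do.

```python
FENCE = "`" * 3  # three backticks

def build_request(prompt, output_format):
    # Assumed request shape; real field names depend on your provider
    return {
        "messages": [
            {"role": "user", "content": prompt},
            # Pre-fill: the model continues from this opening fence
            {"role": "assistant", "content": FENCE + output_format},
        ],
        "stop_sequences": [FENCE],
    }

def apply_stop(text, stop_sequences):
    # Simulate generation ending at the earliest stop sequence
    positions = [text.find(stop) for stop in stop_sequences if stop in text]
    return text[:min(positions, default=len(text))]

request = build_request("Return a JSON object with a set to 1", "json")

# Made-up continuation: the code, a closing fence, then unwanted commentary
continuation = '\n{"a": 1}\n' + FENCE + "\nHope this helps!"
output = apply_stop(continuation, request["stop_sequences"])

print(output.strip())  # prints: {"a": 1}
```

The output still carries surrounding newlines, which the validators' strip() call removes before parsing.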

Combining Scores

First, pick the validator that matches each test case:

python
def grade_syntax(output, test_case):
    if test_case["format"] == "json":
        return validate_json(output)
    if test_case["format"] == "python":
        return validate_python(output)
    return validate_regex(output)

The final step is to merge the model grader's score with the code grader's syntax score. A simple approach is to average the two inside run_test_case:

python
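# Content quality, judged by the model grader
model_grade = grade_by_model(test_case, output)
model_score = model_grade["score"]
# Syntax validity (10 or 0), judged by the code grader
syntax_score = grade_syntax(output, test_case)

score = (model_score + syntax_score) / 2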

This gives equal weight to content quality (from the model grader) and syntax validity (from the code grader). You can adjust the weighting based on which matters more for your use case.
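One way to make the weighting adjustable is a weighted average. This is a minimal sketch, assuming the model grader scores on the same scale as the syntax check (a maximum of 10); combine_scores and syntax_weight are hypothetical names.

```python
def combine_scores(model_score, syntax_score, syntax_weight=0.5):
    # Hypothetical helper: weighted average of the two grader scores.
    # Assumes both scores share the same scale.
    if not 0 <= syntax_weight <= 1:
        raise ValueError("syntax_weight must be between 0 and 1")
    return (1 - syntax_weight) * model_score + syntax_weight * syntax_score

# A weight of 0.5 reproduces the simple average
print(combine_scores(8, 10))                     # prints: 9.0
print(combine_scores(8, 0))                      # prints: 4.0

# A lower weight softens the penalty for a syntax failure
print(combine_scores(8, 0, syntax_weight=0.25))  # prints: 6.0
```

If the output feeds directly into another program, a higher syntax_weight may make sense, since output that fails to parse is unusable there.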

Interpreting Results

Running the evaluation gives you a combined score that reflects both the content quality and the syntax validity of the generated code. A single score tells you little in isolation; the value comes from comparing scores as you iterate on your prompt.

Treat your first score as a baseline, then re-run the evaluation on the same dataset after each prompt change to see whether it produces better, more reliable code.
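A comparison between two prompt versions could be sketched as follows, assuming each run produces one combined score per test case in the same order. The helper compare_runs is hypothetical, and the scores are placeholder values rather than real results.

```python
from statistics import mean

def compare_runs(baseline, candidate):
    # Hypothetical helper; assumes both lists cover the same cases in order
    if len(baseline) != len(candidate):
        raise ValueError("runs must cover the same test cases")
    change = mean(candidate) - mean(baseline)
    # Indexes of cases that scored lower with the new prompt
    regressions = [
        index
        for index, (old, new) in enumerate(zip(baseline, candidate))
        if new < old
    ]
    return change, regressions

# Placeholder scores for illustration only
baseline_scores = [9.0, 4.0, 8.5, 3.5]
candidate_scores = [9.5, 9.0, 7.5, 9.0]

change, regressions = compare_runs(baseline_scores, candidate_scores)
print(change, regressions)  # prints: 2.5 [2]
```

Listing regressions alongside the change in the average is useful because a higher average can hide individual cases that got worse.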