Computer use lets Claude interact directly with a desktop environment, controlling a computer much as a human would: looking at the screen, clicking, and typing. This makes it useful for automation, testing, and multi-step workflows that text generation alone cannot complete.

[Figure: Roadmap of three stages: a demonstration of computer use, how computer use works, and setting up a reference implementation.]

What Computer Use Can Do

Instead of only describing what to do or generating code, Claude can perform tasks by:

  • Taking screenshots to see what's on screen
  • Clicking buttons and links
  • Typing text into forms and applications
  • Navigating between different applications and browser tabs
  • Following multi-step processes that require visual feedback

These abilities are particularly valuable for quality assurance (QA) testing, where you need to interact with a user interface and verify that it behaves as expected.
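
Claude does not move the mouse itself: it requests an action, and code in your environment carries it out. Here is a minimal sketch of that translation step, assuming a Linux desktop with xdotool and scrot installed. The function to_command is hypothetical.

```python
def to_command(name: str, tool_input: dict, screenshot_path: str = "/tmp/screen.png") -> list[str]:
    """Hypothetical helper: turn one requested action into a command to run."""
    if name == "screenshot":
        # scrot saves the current screen to the given (hypothetical) path.
        return ["scrot", screenshot_path]

    if name == "left_click":
        coordinate = tool_input.get("coordinate")
        if coordinate is None:
            # coordinate is optional; without it, click where the cursor already is.
            return ["xdotool", "click", "1"]
        x, y = coordinate
        # Move the pointer, then click button 1 (the left button).
        return ["xdotool", "mousemove", str(x), str(y), "click", "1"]

    if name == "type":
        # "--" keeps text that starts with "-" from being read as an option.
        return ["xdotool", "type", "--", tool_input["text"]]

    if name == "key":
        return ["xdotool", "key", "--", tool_input["text"]]

    raise ValueError(f"unsupported action: {name}")


print(to_command("key", {"text": "Return"}))
# ['xdotool', 'key', '--', 'Return']
```

Returning an argument list rather than a shell string means the command can be passed to subprocess.run without a shell, so text supplied by the model is never interpreted as shell syntax.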

Real-World Example: Automated QA Testing

Here's a practical scenario. Imagine you've built a React component with an autocomplete feature: users can type @ to mention files or resources. The component seems to work at first glance, but you want to test it thoroughly for edge cases.

[Figure: Text area headed "What do you want to build?" containing "Test" and a mention chip "@document.pdf" with the cursor after it.]

Rather than testing every scenario by hand, you can have Claude handle the QA process through computer use. You give it specific test cases to run:

  1. Verify that typing "Did you read @" displays autocomplete options
  2. Test that pressing Enter properly adds a mention to the text area
  3. Check that pressing Backspace after adding mentions shows the autocomplete list in the correct position
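
One way these test cases might be packaged into a request is sketched here. The app URL, token limit, and build_request helper are hypothetical, and the tool version string has to match your model, so check the current API documentation.

```python
APP_URL = "http://localhost:3000"  # hypothetical address, as seen from the sandbox

TEST_CASES = [
    'Verify that typing "Did you read @" displays autocomplete options',
    "Test that pressing Enter properly adds a mention to the text area",
    "Check that pressing Backspace after adding mentions shows the "
    "autocomplete list in the correct position",
]


def build_request(model: str, url: str, cases: list[str]) -> dict:
    """Hypothetical helper: assemble a request body for one QA run."""
    numbered = "\n".join(f"{i}. {case}" for i, case in enumerate(cases, start=1))
    prompt = (
        f"Open {url} in the browser and run these test cases:\n"
        f"{numbered}\n"
        "Report pass or fail for each one."
    )
    return {
        "model": model,
        "max_tokens": 4096,  # hypothetical limit
        "tools": [
            {
                "type": "computer_toolset_20260801",
            }
        ],
        "messages": [{"role": "user", "content": prompt}],
    }


request = build_request("your-model-name", APP_URL, TEST_CASES)  # placeholder model
print(request["messages"][0]["content"])
```

Keeping the cases in a list makes it easy to add new edge cases and resend the whole suite after each code change.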

[Figure: Claude calls the computer tool with action "key" and text "Return", and "@document.pdf" becomes a mention in the text area.]
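
After a call like this one, Claude needs to see what changed. This sketch performs the requested action and sends a screenshot back as the tool result, assuming the usual tool_use and tool_result block shapes. The handle_tool_use function, its perform and capture callbacks, and the ID are hypothetical stand-ins.

```python
import base64
from typing import Callable


def handle_tool_use(
    block: dict,
    perform: Callable[[dict], None],  # hypothetical: executes the action
    capture: Callable[[], bytes],  # hypothetical: returns PNG bytes of the screen
) -> dict:
    """Run one requested action, then package a screenshot as the result."""
    perform(block["input"])
    encoded = base64.b64encode(capture()).decode("ascii")
    return {
        "type": "tool_result",
        "tool_use_id": block["id"],  # links the result to the request
        "content": [
            {
                "type": "image",
                "source": {"type": "base64", "media_type": "image/png", "data": encoded},
            }
        ],
    }


# The call from the example, with a placeholder ID.
tool_use = {
    "type": "tool_use",
    "id": "example-id",
    "name": "computer",
    "input": {"action": "key", "text": "Return"},
}

performed = []  # stub that records actions instead of pressing keys
result = handle_tool_use(tool_use, performed.append, lambda: b"fake-png-bytes")
print(performed)
# [{'action': 'key', 'text': 'Return'}]
```

The result goes back to Claude in the next user message, and the exchange repeats until Claude stops requesting actions.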

Claude works through each test case in turn, taking screenshots, interacting with the interface, and documenting what happens. In this example, the first two tests passed but the third failed: the autocomplete dropdown appeared in the wrong location when the user pressed Backspace.

[Figure: Claude's report. Backspace Autocomplete Positioning fails, with the "document.pdf" list shown at the top of the page.]

How the Testing Process Works

When you give Claude a testing task, it typically follows a structured approach:

  • Opens a browser and navigates to your application
  • Executes each test case step by step
  • Takes screenshots to verify visual behavior
  • Refreshes the page between tests to ensure clean state
  • Documents results with specific details about what passed or failed
  • Provides a summary report with actionable findings
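
Claude carries out these steps itself, but their shape can be sketched as an ordinary test loop: reset, run, record, summarize. Every name here is hypothetical except the third test's title, and the stubbed outcomes simply mirror the example's two passes and one failure.

```python
from dataclasses import dataclass
from typing import Callable


@dataclass
class Result:  # hypothetical record for one test case
    name: str
    passed: bool
    detail: str


def run_suite(
    names: list[str],
    load_page: Callable[[], None],  # hypothetical: open or refresh the app
    run_case: Callable[[str], tuple[bool, str]],  # hypothetical: run and inspect
) -> list[Result]:
    results = []
    for name in names:
        load_page()  # start each case from a clean state
        passed, detail = run_case(name)
        results.append(Result(name, passed, detail))
    return results


def summarize(results: list[Result]) -> str:
    """Give a pass count, then one line per failure."""
    passed = sum(r.passed for r in results)
    lines = [f"{passed}/{len(results)} passed"]
    lines += [f"FAIL {r.name}: {r.detail}" for r in results if not r.passed]
    return "\n".join(lines)


# Stubbed outcomes; the first two titles are hypothetical.
outcomes = {
    "Autocomplete Display": (True, "options shown"),
    "Enter Adds Mention": (True, "mention added"),
    "Backspace Autocomplete Positioning": (False, "list shown at top of page"),
}
results = run_suite(list(outcomes), lambda: None, lambda name: outcomes[name])
print(summarize(results))
# 2/3 passed
# FAIL Backspace Autocomplete Positioning: list shown at top of page
```

Reloading before every case matters because a mention left over from one test could otherwise change the outcome of the next.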

The key advantage is that Claude can catch issues you might miss during manual testing, and it can run the same tests consistently every time you make changes to your code.

Setting Up Computer Use

For security, computer use should run in an isolated environment. A typical setup involves:

  • A Docker container running a desktop environment
  • A browser instance that Claude can control
  • A chat interface where you give Claude instructions
  • Isolation from your main system

This isolation is crucial because it means Claude can interact with applications and websites without any risk to your personal data or system security.
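
As a rough illustration, this sketch builds a restrictive docker run command for such a sandbox. The image name, port, resource limits, and sandbox_command helper are hypothetical; a real image may need different ports or settings, and no-new-privileges can break images that rely on sudo.

```python
import shlex


def sandbox_command(image: str, port: int) -> list[str]:
    """Hypothetical helper: build a docker run command with no host mounts."""
    return [
        "docker", "run",
        "--rm",  # discard the container's filesystem on exit
        "-p", f"127.0.0.1:{port}:{port}",  # reachable only from this machine
        "-e", "ANTHROPIC_API_KEY",  # copy the value from the host environment
        "--memory", "4g",  # hypothetical limit
        "--cpus", "2",  # hypothetical limit
        "--security-opt", "no-new-privileges",  # block privilege escalation
        image,
    ]


command = sandbox_command("my-computer-use-desktop", 8080)  # hypothetical image and port
print(shlex.join(command))
```

The notable omission is any -v flag: without a mounted host directory, the desktop Claude controls has no direct path to your files.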

Best Practices for Computer Use

When working with computer use, keep these guidelines in mind:

  • Be specific about what you want Claude to test or accomplish
  • Provide clear success criteria for each task
  • Break complex workflows into smaller, manageable steps
  • Always run computer use in isolated environments
  • Review Claude's findings and verify important results manually
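
The first three guidelines can be enforced in code by pairing every small step with an explicit success criterion. This is a minimal sketch; the Step class, the render_task function, and the wording of the criteria are hypothetical.

```python
from dataclasses import dataclass


@dataclass
class Step:  # hypothetical: one small action and how to judge it
    instruction: str
    success: str


def render_task(goal: str, steps: list[Step]) -> str:
    """Format a task, rejecting any step that lacks a success criterion."""
    missing = [s.instruction for s in steps if not s.success.strip()]
    if missing:
        raise ValueError(f"no success criterion for: {missing}")

    lines = [f"Goal: {goal}"]
    for i, step in enumerate(steps, start=1):
        lines.append(f"{i}. {step.instruction}")
        lines.append(f"   Pass if: {step.success}")
    return "\n".join(lines)


task = render_task(
    "Test @ mention autocomplete",
    [
        Step('Type "Did you read @"', "a list of options appears"),
        Step("Press Enter", "a mention is added to the text area"),
    ],
)
print(task)
# Goal: Test @ mention autocomplete
# 1. Type "Did you read @"
#    Pass if: a list of options appears
# 2. Press Enter
#    Pass if: a mention is added to the text area
```

Explicit criteria also make manual review faster, since you can compare each of Claude's verdicts against a stated expectation.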

Computer use moves Claude from generating text about tasks to performing them. Whether you're doing QA testing, automating repetitive workflows, or exploring complex applications, it can save substantial time and leave you with documented results to review.