Contextual retrieval improves the accuracy of a RAG pipeline by addressing a fundamental problem: when you split a document into chunks, each chunk loses its connection to the rest of the document.

[Figure: Text chunks, two of them citing incident INC-2023-Q4-011, and the source document feed a prompt asking Claude to situate the chunk.]

The basic idea is simple. After chunking your source document, you ask Claude to add context to each chunk before storing it in your retriever database. This pre-processing step helps "situate" each chunk within the larger document.

How It Works

For each text chunk, you send both the chunk and the original source document to Claude with a prompt like this:

```text
Write a short and succinct snippet of text to situate this chunk within the
overall source document for the purposes of improving search retrieval of the chunk.

Here is the original source document:
<document>
{source_text}
</document>

Here is the chunk we want to situate within the whole document:
<chunk>
{text_chunk}
</chunk>

Answer only with the succinct context and nothing else.
```

Claude might generate context like: "This section is from a larger report about a cross-discipline group. It includes mention of INC-2023-04-011, which is also mentioned in the Cybersecurity Analysis section."

[Figure: Claude's context snippet and an input chunk headed "Section 1: Software Engineering" merge into one contextualized chunk.]

You then combine this generated context with the original chunk text to create a "contextualized chunk" that gets stored in your vector and BM25 indexes.
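A minimal sketch of this combine-and-store step, assuming a retriever that forwards each document to both indexes. `InMemoryIndex`, `Retriever`, `contextualize`, the `original` field, and the chunk body are hypothetical; a real vector index would embed the text and a real BM25 index would tokenize it.

```python
from dataclasses import dataclass, field


@dataclass
class InMemoryIndex:
    """Hypothetical stand-in for a vector or BM25 index; it only records documents."""
    name: str
    documents: list = field(default_factory=list)

    def add_document(self, document):
        self.documents.append(document)


class Retriever:
    """Hypothetical wrapper that sends every document to all of its indexes."""

    def __init__(self, *indexes):
        self.indexes = indexes

    def add_document(self, document):
        for index in self.indexes:
            index.add_document(document)


def contextualize(context, chunk):
    """Hypothetical helper: prepend the generated context to the chunk."""
    return context.strip() + "\n" + chunk


vector_index = InMemoryIndex("vector")
bm25_index = InMemoryIndex("bm25")
retriever = Retriever(vector_index, bm25_index)

context = "This section is from a larger report about a cross-discipline group."
chunk = "Section 1: Software Engineering\nPlaceholder body text."  # invented body

# "original" is an assumed extra field that keeps the unmodified chunk
retriever.add_document({"content": contextualize(context, chunk), "original": chunk})
print(vector_index.documents[0]["content"])
```

Storing the original chunk alongside the contextualized one lets you search on the enriched text while still being able to show or quote the source text unchanged.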

Handling Large Documents

If your source document is too large to fit in a single prompt, you can send a selected subset of its chunks as context instead of the entire document.

[Figure: Nine chunks of a document, with only chunks 1 to 3, 7, and 8 given as context for target chunk 9, as described below.]

For any given chunk you're contextualizing, include:

  • A few chunks from the start of the document (often containing summaries or abstracts)
  • Chunks immediately preceding the target chunk (providing local context)

This approach gives Claude enough information to generate meaningful context while capping the number of chunks in each prompt, no matter how long the document is.
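The selection rule can be sketched as a small function over chunk positions. `context_indices` and its parameter names are hypothetical, and the defaults (three opening chunks, two preceding chunks) are taken from the nine-chunk figure rather than being recommended values.

```python
def context_indices(target, total, num_start=3, num_prev=2):
    """Hypothetical helper: 0-based indices of chunks to send as context."""
    opening = range(min(num_start, total))
    preceding = range(max(0, target - num_prev), target)
    # The set union removes overlap; the target is dropped because the
    # prompt already contains it inside the <chunk> tag
    return sorted((set(opening) | set(preceding)) - {target})


# Target chunk 9 of 9 (index 8), printed as 1-based chunk numbers
print([i + 1 for i in context_indices(8, total=9)])  # [1, 2, 3, 7, 8]

# Near the start, the two ranges overlap and each chunk appears only once
print([i + 1 for i in context_indices(3, total=9)])  # [1, 2, 3]
```

With these defaults, each prompt holds at most six chunks (five for context plus the target), whether the document has nine chunks or several hundred.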

Implementation Example

Here's a basic implementation of the function that generates context for a single chunk:

```python
def add_context(text_chunk, source_text):
    """Return text_chunk with Claude's situating context prepended."""
    # The prompt is left-aligned so no stray indentation is sent to Claude
    prompt = f"""\
Write a short and succinct snippet of text to situate this chunk within the
overall source document for the purposes of improving search retrieval of the chunk.

Here is the original source document:
<document>
{source_text}
</document>

Here is the chunk we want to situate within the whole document:
<chunk>
{text_chunk}
</chunk>

Answer only with the succinct context and nothing else.
"""

    # add_user_message and chat are helpers assumed to be defined elsewhere;
    # chat is expected to return a dict with the reply under "text"
    messages = []
    add_user_message(messages, prompt)
    result = chat(messages)

    return result["text"] + "\n" + text_chunk
```
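`add_context` relies on two helpers, `add_user_message` and `chat`, whose definitions aren't shown here. One possible shape, inferred from how they're called and using the Anthropic Python SDK's `client.messages.create`, is sketched here. `make_chat`, `FakeMessages`, and the model name are hypothetical, and the fake client lets the sketch run without an API key.

```python
from types import SimpleNamespace


def add_user_message(messages, text):
    """Append one user turn to the message list."""
    messages.append({"role": "user", "content": text})


def make_chat(client, model, max_tokens=16000):
    """Hypothetical factory that binds a client and model to a chat function."""
    def chat(messages):
        response = client.messages.create(
            model=model, max_tokens=max_tokens, messages=messages
        )
        # Keep only text blocks and join them into a single string
        text = "".join(b.text for b in response.content if b.type == "text")
        return {"text": text}
    return chat


class FakeMessages:
    """Hypothetical offline stub that mimics the response shape used above."""

    def create(self, model, max_tokens, messages):
        block = SimpleNamespace(type="text", text="Context for this chunk.")
        return SimpleNamespace(content=[block])


fake_client = SimpleNamespace(messages=FakeMessages())
chat = make_chat(fake_client, model="placeholder-model")  # not a real model name

messages = []
add_user_message(messages, "Situate this chunk.")
print(chat(messages)["text"])  # Context for this chunk.
```

To call the Claude API, you would pass `anthropic.Anthropic()` as the client and a current model name. Thinking counts toward `max_tokens`, so leave room for it even though the prompt asks for a short snippet.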

To process a document, loop over its chunks and generate a contextualized version of each one:

python
# Add context to each chunk, then add to the retriever
for i, chunk in enumerate(chunks):
    # Build context from start chunks and preceding chunks
    context_parts = []
    context_parts.extend(chunks[:min(num_start_chunks, len(chunks))])
    
    start_idx = max(0, i - num_prev_chunks)
    context_parts.extend(chunks[start_idx:i])
    
    context = "\n".join(context_parts)
    
    contextualized_chunk = add_context(chunk, context)
    retriever.add_document({"content": contextualized_chunk})

Expected Results

The generated context tells the retriever where a chunk sits in the document and how it relates to neighboring sections. For example, Claude might describe a chunk as "Section 2 of an Annual Interdisciplinary Research Review, detailing software engineering efforts to resolve stability issues in Project Phoenix. It follows the Methodology section and precedes Financial Analysis, forming part of a comprehensive report that covers ten research domains across the organization."

Because this context is indexed along with the chunk, the retrieval system can match queries not only on what each chunk contains but also on where it fits in the document and how it relates to other sections. You might not see dramatic improvements with simple documents, but contextual retrieval becomes more valuable as documents grow more complex, with cross-references and dependencies between sections.
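A toy sketch of the effect on keyword search, using a compact BM25 scorer. The chunks, context snippets, and query are invented for illustration, `tokenize` and `bm25_scores` are hypothetical helpers, and `k1` and `b` are commonly used defaults rather than tuned values.

```python
import math
import re
from collections import Counter


def tokenize(text):
    """Hypothetical tokenizer: lowercase alphanumeric runs."""
    return re.findall(r"[a-z0-9]+", text.lower())


def bm25_scores(query, docs, k1=1.5, b=0.75):
    """Hypothetical helper: one BM25 score per document."""
    tokenized = [tokenize(doc) for doc in docs]
    n = len(tokenized)
    avg_len = sum(len(doc) for doc in tokenized) / n
    # Number of documents that contain each term
    doc_freq = Counter(term for doc in tokenized for term in set(doc))

    scores = []
    for doc in tokenized:
        tf = Counter(doc)
        length_norm = k1 * (1 - b + b * len(doc) / avg_len)
        score = 0.0
        for term in set(tokenize(query)):
            if tf[term] == 0:
                continue
            idf = math.log(1 + (n - doc_freq[term] + 0.5) / (doc_freq[term] + 0.5))
            score += idf * tf[term] * (k1 + 1) / (tf[term] + length_norm)
        scores.append(score)
    return scores


# Invented chunks and context snippets
chunks = [
    "The team fixed a memory leak and crashes dropped.",
    "Quarterly spending stayed within budget.",
]
contexts = [
    "Software engineering section on Project Phoenix stability.",
    "Financial Analysis section of the annual review.",
]
contextualized = [ctx + "\n" + chunk for ctx, chunk in zip(contexts, chunks)]

query = "Project Phoenix stability"
before = bm25_scores(query, chunks)
after = bm25_scores(query, contextualized)
print(before)  # [0.0, 0.0]
print(after[0] > after[1])  # True
```

The first chunk never names the project, so the query can't match it on its own. Once the context snippet is prepended, the query terms appear in the indexed text and that chunk ranks first.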