Beyond crafting better prompts, there are two powerful techniques for controlling Claude's output: prefilled assistant messages and stop sequences. Prefilling controls how Claude's response begins, and stop sequences control where it ends.

Prefilled Assistant Messages

Message prefilling lets you provide the beginning of Claude's response, which strongly influences the direction of its answer. Instead of letting Claude decide how to start its response, you give it a specific opening that steers the conversation.

[Figure: the user message "Is tea or coffee better at breakfast?" is sent to Claude, which returns an assistant message shown as "???".]

Here's how it works: you build your normal list of messages with the user's question, then append an assistant message containing the start of the response you want. Because the conversation now ends on an assistant turn, Claude treats that text as a reply it has already begun and continues from where it left off.
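To make that message list concrete, here is a minimal sketch. The bodies of add_user_message and add_assistant_message are assumptions (this lesson calls them without showing their definitions); they use the role/content layout of the Bedrock Converse API.

```python
# Assumed implementations: the lesson's own helpers may differ in detail.
def add_user_message(messages, text):
    messages.append({"role": "user", "content": [{"text": text}]})


def add_assistant_message(messages, text):
    messages.append({"role": "assistant", "content": [{"text": text}]})


messages = []
add_user_message(messages, "Is tea or coffee better at breakfast?")
# The final message has the assistant role, which is what makes it a prefill.
add_assistant_message(messages, "Coffee is better because")

print([message["role"] for message in messages])  # ['user', 'assistant']
```

No special flag marks the prefill; its position as the last message in the list is what matters.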

[Figure: Claude continues the prefilled text with "it has higher caffeine content which helps with alertness in the morning".]

For example, if you ask "Is tea or coffee better at breakfast?" and prefill with "Coffee is better because", Claude continues from that point and builds a case for coffee. The key insight is that Claude picks up exactly where your prefilled text ends; it won't repeat what you've written.

Let's see this in practice:

python
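# Assumes add_user_message, add_assistant_message, and chat are already defined
messages = []
add_user_message(messages, "Is coffee or tea better for breakfast?")
# The trailing assistant message is the prefill that Claude will continue
add_assistant_message(messages, "Coffee is better because")

chat(messages)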

This returns something like "it has more caffeine." Because the response contains only the continuation, you need to join it to your prefilled text to get the complete answer: "Coffee is better because it has more caffeine."
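One way to do that joining is sketched here. The join_prefill helper is hypothetical, and it assumes the prefill is prose that ends on a complete word, so exactly one space belongs between the two parts.

```python
def join_prefill(prefill, continuation):
    """Hypothetical helper: rebuild the full reply from its two parts."""
    # lstrip() avoids a double space if the continuation starts with one.
    return f"{prefill} {continuation.lstrip()}"


prefill = "Coffee is better because"
continuation = "it has more caffeine."  # stands in for the result of chat(messages)

full_response = join_prefill(prefill, continuation)
print(full_response)  # Coffee is better because it has more caffeine.
```

If the prefill ends mid-word or on a symbol such as an opening brace, plain concatenation (prefill + continuation) is likely the safer choice, since an inserted space could change the result.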

You can steer Claude in any direction by changing your prefilled text:

  • "Tea is better because" - steers the answer toward tea
  • "They are the same because" - steers the answer toward a neutral position
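To compare these directions side by side, you could ask the same question once per prefill. In this sketch, ask_with_prefill is a hypothetical helper and fake_chat is a stub so the code runs offline; it assumes you would pass your real chat function in its place.

```python
def ask_with_prefill(chat_fn, question, prefill):
    """Hypothetical helper: send one question with one prefill."""
    # A fresh list per call keeps one prefill from leaking into the next request.
    messages = [
        {"role": "user", "content": [{"text": question}]},
        {"role": "assistant", "content": [{"text": prefill}]},
    ]
    return f"{prefill} {chat_fn(messages).lstrip()}"


def fake_chat(messages):
    # Stub standing in for a real model call; always returns a placeholder.
    return "<model continuation>"


prefills = [
    "Coffee is better because",
    "Tea is better because",
    "They are the same because",
]
question = "Is coffee or tea better for breakfast?"

answers = [ask_with_prefill(fake_chat, question, p) for p in prefills]
for answer in answers:
    print(answer)
```

The question never changes between calls, so the prefill is the only input that differs from one request to the next.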

Stop Sequences

Stop sequences end Claude's response the moment it generates a specific piece of text. This is useful when you want to cut output off at a particular point or keep Claude from continuing past a certain marker.

[Figure: the user message "Count from 1 to 10" is sent to Claude with the stop sequence "5", and the reply is "1, 2, 3, 4,".]

The concept is straightforward: you provide a list of strings, and as soon as Claude generates any of those strings, it stops and returns whatever it has generated so far. The stop sequence itself is not included in the response.
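The rule can be simulated locally. This is a simplified model of the behavior, not the service's actual implementation: generate_until_stop is a hypothetical function, and the list of pieces stands in for text arriving from the model a little at a time.

```python
def generate_until_stop(pieces, stop_sequences):
    """Hypothetical simulation of stop-sequence handling."""
    output = ""
    for piece in pieces:
        output += piece
        # Positions of every stop sequence that now appears in the output.
        hits = [output.find(s) for s in stop_sequences if s in output]
        if hits:
            # Cut just before the match so the stop sequence is excluded.
            return output[: min(hits)]
    return output  # no stop sequence was ever generated


pieces = [f"{n}, " for n in range(1, 11)]  # "1, ", "2, ", ..., "10, "
result = generate_until_stop(pieces, ["5"])
print(repr(result))  # '1, 2, 3, 4, '
```

The loop returns as soon as a match appears, so nothing after "5" is ever consumed.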

To use stop sequences, you need to modify your chat function to accept them as a parameter:

python
def chat(messages, system=None, temperature=1.0, stop_sequences=[]):
    params = {
        "modelId": model_id,
        "messages": messages,
        "inferenceConfig": {
            "temperature": temperature,
            "stopSequences": stop_sequences
        },
    }

    if system:
        params["system"] = [{"text": system}]

    response = client.converse(**params)
    return response["output"]["message"]["content"][0]["text"]
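Since chat returns only the text, and the stop sequence is left out of it, the caller can't see why generation ended. The Converse response also carries a stopReason field, so a sketch like this one could surface it. The parse_response helper is hypothetical, and sample_response is a hand-written, trimmed-down example rather than real API output.

```python
def parse_response(response):
    """Hypothetical helper: return the text and whether a stop sequence fired."""
    text = response["output"]["message"]["content"][0]["text"]
    hit_stop_sequence = response["stopReason"] == "stop_sequence"
    return text, hit_stop_sequence


# Assumed, abbreviated shape of a client.converse(...) result.
sample_response = {
    "output": {
        "message": {"role": "assistant", "content": [{"text": "1, 2, 3, 4,"}]}
    },
    "stopReason": "stop_sequence",
}

print(parse_response(sample_response))  # ('1, 2, 3, 4,', True)
```

A different value, such as "end_turn", would indicate that Claude finished on its own instead.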

Here's a practical example:

python
messages = []
add_user_message(messages, "Count from 1 to 10")

chat(messages, stop_sequences=["5"])

This returns something like "1, 2, 3, 4," and stops before the "5". You can also specify multiple stop sequences, and Claude stops at whichever one it generates first:

python
chat(messages, stop_sequences=["5", "3, 4"])
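Assuming Claude counts in the same comma-separated format, "3, 4" is completed before "5" appears, so it should be the sequence that ends this call. The hypothetical first_stop function sketches that reasoning by scanning a fixed string one character at a time.

```python
def first_stop(text, stop_sequences):
    """Hypothetical helper: return (kept_text, matched_stop_sequence)."""
    for end in range(1, len(text) + 1):
        for stop in stop_sequences:
            # Does text[:end] finish with this stop sequence?
            if text.endswith(stop, 0, end):
                return text[: end - len(stop)], stop
    return text, None  # nothing matched


# Assumed full output if no stop sequence were set.
full_count = ", ".join(str(n) for n in range(1, 11))

print(first_stop(full_count, ["5", "3, 4"]))  # ('1, 2, ', '3, 4')
```

Swapping the two strings in the list gives the same result here: what counts is which one shows up first in the output.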

Stop sequences are particularly useful for:

  • Controlling the length of responses
  • Stopping at natural breakpoints in structured output
  • Preventing Claude from continuing past specific markers or delimiters
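The delimiter case pairs naturally with prefilling: open a marker in the prefill and use the matching closing marker as the stop sequence. In this minimal sketch, build_tagged_request, the answer tags, and "your-model-id" are all illustrative assumptions; the code only builds the request parameters and does not call the API.

```python
def build_tagged_request(model_id, question):
    """Hypothetical helper: request only the text between two markers."""
    return {
        "modelId": model_id,
        "messages": [
            {"role": "user", "content": [{"text": question}]},
            # Prefill: the reply starts just inside the opening tag.
            {"role": "assistant", "content": [{"text": "<answer>"}]},
        ],
        # Stop sequence: generation ends if the closing tag is produced.
        "inferenceConfig": {"stopSequences": ["</answer>"]},
    }


params = build_tagged_request(
    "your-model-id",  # placeholder value
    "Name one breakfast drink. Put it inside <answer> tags.",
)
# With a real client, you would then call client.converse(**params).
print(params["inferenceConfig"])  # {'stopSequences': ['</answer>']}
```

Because the prefill isn't repeated and the stop sequence isn't included, the returned text should contain neither tag, provided Claude closes the tag as asked.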

Both techniques give you fine-grained control over Claude's output: a prefill fixes the opening text and a stop sequence sets the cutoff point, neither of which prompting alone can guarantee.