MCP servers can define prompts: pre-written, tested instructions that clients can offer to users instead of having them write their own from scratch. Think of a prompt as a carefully crafted template that usually gives better results than a request written on the spot.

Why Use Prompts?

Let's say you want Claude to reformat a document into Markdown. You could just ask "Convert report.pdf to markdown" and it would work fine. But you'd probably get much better results from a detailed, thoroughly tested prompt that covers edge cases and gives specific formatting instructions.

Figure: side by side, the user's one-line prompt and a long server prompt that casts Claude as a document conversion specialist.

The idea is simple: as MCP server developers, we spend the time to write and test good prompts once, then make them available to anyone using our server. Users get better results without having to become prompt engineering experts themselves.

Defining a Prompt

Prompts use a decorator pattern similar to the one used for tools and resources. Here's the basic structure:

python
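from mcp.server.fastmcp import FastMCP
from mcp.server.fastmcp.prompts import base
from pydantic import Field

mcp = FastMCP("DocumentMCP")  # placeholder name; reuse your existing server object

@mcp.prompt(
    name="format",
    description="Rewrites the contents of the document in Markdown format."
)
def format_document(
    doc_id: str = Field(description="Id of the document to format")
) -> list[base.Message]:
    # Return a list of messages (empty until the prompt text is written)
    return []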

The function returns a list of messages that the client can send to Claude. Because it is a list, a single prompt can include several user and assistant messages when one message isn't enough.
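
To see what the decorator pattern and a multi-message prompt look like without the SDK, here is a rough standard-library sketch. The PROMPTS registry, the prompt decorator, the format_with_example prompt, and the plain dictionaries used as messages are all hypothetical stand-ins, not the SDK's actual internals.

```python
from typing import Callable

# Hypothetical registry standing in for the server's list of prompts.
PROMPTS: dict[str, dict] = {}


def prompt(name: str, description: str) -> Callable:
    """Hypothetical decorator: record a function under a prompt name."""
    def register(fn: Callable) -> Callable:
        PROMPTS[name] = {"description": description, "render": fn}
        return fn  # the function itself is left unchanged
    return register


@prompt(
    name="format_with_example",  # hypothetical prompt name
    description="Formats a document after showing one worked example.",
)
def format_with_example(doc_id: str) -> list[dict]:
    return [
        # A made-up request and reply that demonstrate the desired style.
        {"role": "user", "content": "Format as Markdown: Title: Notes. Items: a, b"},
        {"role": "assistant", "content": "# Notes\n\n- a\n- b"},
        # The real request, with the argument interpolated.
        {"role": "user", "content": f"Now format document {doc_id} the same way."},
    ]


messages = PROMPTS["format_with_example"]["render"](doc_id="report.pdf")
print([m["role"] for m in messages])  # ['user', 'assistant', 'user']
```

With the SDK, the same three turns would be written with base.UserMessage and base.AssistantMessage instead of dictionaries.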

Building the Format Prompt

For our document server, we'll create a prompt that reformats documents into Markdown. The prompt doesn't call any tools itself; it tells Claude what to do. It needs to:

  • Take a document ID as input
  • Have Claude fetch the document with the read_doc_contents tool
  • Have Claude reformat it with proper Markdown syntax
  • Have Claude save the changes back to the document with the edit_document tool
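
The steps above can be sketched as plain function calls. This is only an approximation: the in-memory docs store, its sample text, and the old_str/new_str parameters of edit_document are assumptions, and the hypothetical to_markdown helper stands in for the rewriting that Claude would do.

```python
# Assumed in-memory store with placeholder text.
docs = {"report.pdf": "Summary\nFirst point\nSecond point"}


def read_doc_contents(doc_id: str) -> str:
    if doc_id not in docs:
        raise ValueError(f"No document with id {doc_id}")
    return docs[doc_id]


def edit_document(doc_id: str, old_str: str, new_str: str) -> None:
    # Assumed signature: replace old_str with new_str in the document.
    docs[doc_id] = read_doc_contents(doc_id).replace(old_str, new_str)


def to_markdown(text: str) -> str:
    # Hypothetical stand-in for Claude: first line becomes a header,
    # the remaining lines become bullet points.
    title, *rest = text.splitlines()
    return "\n".join([f"# {title}", ""] + [f"- {line}" for line in rest])


def reformat(doc_id: str) -> None:          # take a document ID
    original = read_doc_contents(doc_id)    # get the document
    formatted = to_markdown(original)       # reformat it
    edit_document(doc_id, original, formatted)  # save the changes


reformat("report.pdf")
print(docs["report.pdf"])
```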

Here's how the prompt itself is implemented:

python
def format_document(
    doc_id: str = Field(description="Id of the document to format")
) -> list[base.Message]:
    prompt = f"""
Your goal is to reformat a document to be written with markdown syntax.

The id of the document you need to reformat is:

{doc_id}


Add in headers, bullet points, tables, etc as necessary. Feel free to add in structure.
Use the 'edit_document' tool to edit the document. After the document has been reformatted...
"""
    
    return [
        base.UserMessage(prompt)
    ]
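
The prompt text sits flush left because a triple-quoted string keeps its indentation, and any leading spaces would end up in the message. If you'd rather indent it with the rest of the function, one possible alternative is textwrap.dedent, sketched here with a shortened prompt and a hypothetical build_prompt helper.

```python
from textwrap import dedent


def build_prompt(doc_id: str) -> str:  # hypothetical helper
    # Dedent the template first, then fill in the argument.
    template = dedent("""
        Your goal is to reformat a document to be written with markdown syntax.

        The id of the document you need to reformat is:
        {doc_id}
    """).strip()
    return template.format(doc_id=doc_id)


text = build_prompt("report.pdf")
print(text)
```

Dedenting before interpolating means an argument that contains a newline can't change how much indentation gets removed.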

Testing the Prompt

Once you've defined your prompt, you can test it with the MCP Inspector. Open the Prompts tab, select your prompt, and fill in the required arguments (for format, just doc_id).
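
Behind the form, a client asks the server for a prompt with a JSON-RPC prompts/get request. The sketch below builds roughly what that request looks like for our format prompt; the get_prompt_request helper and the request id are assumptions for illustration.

```python
import json


def get_prompt_request(request_id: int, name: str, arguments: dict[str, str]) -> str:
    """Hypothetical helper: serialize a prompts/get request."""
    return json.dumps({
        "jsonrpc": "2.0",
        "id": request_id,          # lets the client match the response
        "method": "prompts/get",
        "params": {
            "name": name,            # the name passed to @mcp.prompt
            "arguments": arguments,  # argument names mapped to string values
        },
    })


request = get_prompt_request(1, "format", {"doc_id": "outlook.pdf"})
print(request)
```

The request uses the prompt's registered name, format, rather than the Python function name, format_document.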

Figure: MCP Inspector Prompts tab showing the "format" prompt with doc_id set to outlook.pdf, and the generated user message.

The Inspector shows the generated messages that would be sent to Claude. Use them to check that arguments are interpolated correctly and that the prompt contains all the necessary instructions.
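
The same two checks can be automated. This is a minimal sketch, assuming you already have the generated message as a string; find_problems and the two sample prompts are hypothetical.

```python
def find_problems(text: str, doc_id: str, tools: list[str]) -> list[str]:
    """Hypothetical checker: list what is wrong with a rendered prompt."""
    problems = []
    if doc_id not in text:
        problems.append("document id missing")
    if "{doc_id}" in text:
        # Typical symptom of a missing f prefix on the string.
        problems.append("placeholder not interpolated")
    # Each tool Claude should use ought to be named in the instructions.
    problems += [f"tool not mentioned: {t}" for t in tools if t not in text]
    return problems


# Made-up rendered prompts: one complete, one broken.
good = "Reformat outlook.pdf. Use the 'edit_document' tool to edit it."
bad = "Reformat {doc_id}."

print(find_problems(good, "outlook.pdf", ["edit_document"]))  # []
print(find_problems(bad, "outlook.pdf", ["edit_document"]))
```

String checks like these only confirm that the pieces are present; whether Claude follows the instructions well still has to be judged by running the prompt.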

Key Benefits

  • Quality Control - Server authors can test and refine prompts before users see them
  • Consistency - Everyone gets the same high-quality prompt instead of improvising
  • Specialization - Prompts can be tailored to your server's specific domain and capabilities
  • Reusability - Multiple client applications can use the same well-crafted prompts
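
Reusability works because every client receives the same message structure and only has to adapt it to its model's API. As a rough sketch, a client might convert a prompts/get result into Claude-style messages like this; the sample result and the to_claude_messages helper are hypothetical, and only text content is handled.

```python
# Hypothetical prompts/get result containing one text message.
result = {
    "messages": [
        {"role": "user", "content": {"type": "text", "text": "Reformat outlook.pdf"}}
    ]
}


def to_claude_messages(result: dict) -> list[dict]:
    """Hypothetical helper: keep each role and unwrap its text content."""
    converted = []
    for message in result["messages"]:
        content = message["content"]
        if content["type"] != "text":
            # Assumption: this client only supports text prompts.
            raise ValueError(f"Unsupported content type: {content['type']}")
        converted.append({"role": message["role"], "content": content["text"]})
    return converted


claude_messages = to_claude_messages(result)
print(claude_messages)  # [{'role': 'user', 'content': 'Reformat outlook.pdf'}]
```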

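Remember to import the base module for message types such as UserMessage, along with Pydantic's Field for describing arguments:

python
from mcp.server.fastmcp.prompts import base
from pydantic import Field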

Prompts are particularly valuable when your MCP server has a specific focus, such as document management, data analysis, or code generation. You can give users well-tested prompts that make effective use of your server's tools.