Resources in MCP servers let you expose data to clients, much like GET request handlers in a typical HTTP server. Use them when a client needs to fetch information rather than perform an action.

Understanding Resources

Think of resources as read-only endpoints that can return any type of data, such as strings, JSON, or binary files. You set a mime_type to give the client a hint about what kind of data you're returning, so it can decide how to parse or display it.
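Here's a minimal sketch of how a client might act on that hint. The field names (mimeType, text, blob) follow the MCP specification's resource contents, while the decode_contents helper and the sample values are hypothetical, and a real client would likely handle more MIME types.

```python
import base64
import json


# Hypothetical helper, not part of the MCP SDK.
def decode_contents(item: dict):
    """Turn one resource content item into a Python value."""
    # Binary data arrives base64-encoded in the "blob" field.
    if "blob" in item:
        return base64.b64decode(item["blob"])
    # Text arrives in "text"; the MIME type hints at how to parse it.
    if item.get("mimeType") == "application/json":
        return json.loads(item["text"])
    return item["text"]


# Assumption: these sample items are made up for illustration.
names = decode_contents({"mimeType": "application/json", "text": '["report.md"]'})
body = decode_contents({"mimeType": "text/plain", "text": "hello"})
raw = decode_contents({"mimeType": "application/octet-stream", "blob": "AAE="})

print(names)  # ['report.md']
print(body)   # hello
print(raw)    # b'\x00\x01'
```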

[Figure: an MCP server holding two resources, the direct list_docs and the templated fetch_doc, both defined under Implementing Resources.]

Each resource is identified by a URI, which acts as its address. When a client needs data, it sends a ReadResourceRequest containing that URI, and your server responds with the resource's contents.
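To make that exchange concrete, here's a rough sketch of the messages as plain dictionaries. The resources/read method and the contents list follow the MCP specification's JSON-RPC format. The handle_read function and its lookup table are hypothetical stand-ins for work the SDK does for you, and error handling is left out.

```python
import json

# Assumption: a made-up lookup table mapping URI -> (MIME type, text).
RESOURCES = {
    "docs://documents": ("application/json", json.dumps(["report.md", "plan.md"])),
}


# Hypothetical handler, not part of the MCP SDK.
def handle_read(request: dict) -> dict:
    """Build the JSON-RPC response for a resources/read request."""
    uri = request["params"]["uri"]
    mime_type, text = RESOURCES[uri]
    return {
        "jsonrpc": "2.0",
        "id": request["id"],  # Echo the id so the client can pair the reply.
        "result": {"contents": [{"uri": uri, "mimeType": mime_type, "text": text}]},
    }


# The client names the resource it wants through the URI alone.
request = {
    "jsonrpc": "2.0",
    "id": 1,
    "method": "resources/read",
    "params": {"uri": "docs://documents"},
}
response = handle_read(request)
print(json.dumps(response, indent=2))
```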

Two Types of Resources

There are two main types of resources you can create:

  • Direct Resources - Have static URIs that don't contain any parameters (like docs://documents)
  • Templated Resources - Include parameters in their URIs (like docs://documents/{doc_id})

[Figure: a Direct Resource, with no URI parameters, beside a Templated Resource, whose URI parameters the Python SDK passes to your function.]

For templated resources, the Python SDK automatically parses parameters from the URI and passes them to your function as keyword arguments. Each parameter name in the URI must therefore match an argument name in your function: {doc_id} in the URI maps to an argument called doc_id.
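As a minimal sketch of the idea, a template can be turned into a regular expression with named groups. This is not the SDK's own code: match_template, describe_doc, and the document name are hypothetical, and it assumes each parameter fills a single path segment with no slashes.

```python
import re
from typing import Optional


# Hypothetical helper, not part of the MCP SDK.
def match_template(template: str, uri: str) -> Optional[dict]:
    """Return the URI's parameters, or None if it doesn't fit the template."""
    # Splitting on {name} leaves literal text at even indexes, names at odd ones.
    parts = re.split(r"\{(\w+)\}", template)
    pattern = "".join(
        # Assumption: a parameter never contains "/".
        f"(?P<{part}>[^/]+)" if i % 2 else re.escape(part)
        for i, part in enumerate(parts)
    )
    match = re.fullmatch(pattern, uri)
    return match.groupdict() if match else None


# Hypothetical handler whose argument name matches the template parameter.
def describe_doc(doc_id: str) -> str:
    return f"Requested {doc_id}"


params = match_template("docs://documents/{doc_id}", "docs://documents/report.md")
print(params)                  # {'doc_id': 'report.md'}
print(describe_doc(**params))  # Requested report.md
```

The ** unpacking in the last line is why the names have to agree: a function that called its argument name instead of doc_id could not accept this dictionary.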

Implementing Resources

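You create resources with the @mcp.resource() decorator. Here's how to implement both types, assuming a FastMCP server and a docs dictionary whose name and sample entries are placeholders for your own:

```python
from mcp.server.fastmcp import FastMCP

# Assumption: the server name and sample documents are placeholders.
mcp = FastMCP("DocumentMCP")
docs = {"report.md": "Sample report text.", "plan.md": "Sample plan text."}

# Direct resource: a static URI that returns every document id.
@mcp.resource(
    "docs://documents",
    mime_type="application/json"
)
def list_docs() -> list[str]:
    return list(docs.keys())

# Templated resource: {doc_id} in the URI is passed in as doc_id.
@mcp.resource(
    "docs://documents/{doc_id}",
    mime_type="text/plain"
)
def fetch_doc(doc_id: str) -> str:
    if doc_id not in docs:
        raise ValueError(f"Doc with id {doc_id} not found")
    return docs[doc_id]
```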

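The MCP Python SDK automatically serializes your return value: strings are sent as text, bytes as binary data, and other values such as lists and dictionaries as JSON. You don't need to convert data to JSON strings yourself; just return the appropriate Python data structure.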
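Here's an approximate sketch of what that conversion step involves. The to_contents helper and sample values are hypothetical, and it uses the standard library's json module, so the SDK's exact formatting and supported types may differ.

```python
import base64
import json


# Hypothetical helper, not part of the MCP SDK.
def to_contents(uri: str, mime_type: str, value) -> dict:
    """Wrap a resource function's return value as a content item."""
    item = {"uri": uri, "mimeType": mime_type}
    if isinstance(value, bytes):
        # JSON can't carry raw bytes, so encode them as base64.
        item["blob"] = base64.b64encode(value).decode("ascii")
    elif isinstance(value, str):
        # Strings pass through unchanged.
        item["text"] = value
    else:
        # Assumption: anything else is JSON-serializable.
        item["text"] = json.dumps(value)
    return item


listing = to_contents("docs://documents", "application/json", ["report.md", "plan.md"])
single = to_contents("docs://documents/report.md", "text/plain", "Sample report text.")

print(listing["text"])  # ["report.md", "plan.md"]
print(single["text"])   # Sample report text.
```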

Testing Your Resources

You can test resources with the MCP Inspector. Start your server with uv run mcp dev mcp_server.py, then open the Inspector URL printed in your terminal.

[Figure: the MCP Inspector Resources tab, showing the docs://documents resource, the fetch_doc template, and a JSON response listing six documents.]

The Inspector separates direct resources from templated ones. Direct resources appear in the main "Resources" section, while templated resources show up under "Resource Templates". Click a resource to read it and see the exact response structure your server returns; for a template, enter a value for each parameter first.
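That split mirrors the protocol, which lists the two kinds through separate methods, resources/list and resources/templates/list. The sketch below shows roughly how the two results differ. The registry and the list_result helper are hypothetical, and it assumes that a brace in the URI marks a template.

```python
# Assumption: a made-up registry of (URI, name, MIME type) entries.
REGISTRY = [
    ("docs://documents", "list_docs", "application/json"),
    ("docs://documents/{doc_id}", "fetch_doc", "text/plain"),
]


# Hypothetical helper, not part of the MCP SDK.
def list_result(method: str) -> dict:
    """Build the result payload for one of the two listing methods."""
    if method == "resources/list":
        # Direct resources have a concrete "uri" the client can read as is.
        return {"resources": [
            {"uri": uri, "name": name, "mimeType": mime}
            for uri, name, mime in REGISTRY if "{" not in uri
        ]}
    if method == "resources/templates/list":
        # Templates have a "uriTemplate" the client must fill in first.
        return {"resourceTemplates": [
            {"uriTemplate": uri, "name": name, "mimeType": mime}
            for uri, name, mime in REGISTRY if "{" in uri
        ]}
    raise ValueError(f"Unknown method: {method}")


direct = list_result("resources/list")["resources"]
templated = list_result("resources/templates/list")["resourceTemplates"]

print([r["name"] for r in direct])     # ['list_docs']
print([r["name"] for r in templated])  # ['fetch_doc']
```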

Practical Use Cases

Resources are ideal for:

  • Providing autocomplete data (like document lists)
  • Fetching file contents or database records
  • Exposing configuration data
  • Serving any read-only information your client needs

The key advantage is that the client can fetch data on its own initiative, without waiting for the model to call a tool. This makes resources a good fit for features like document mentions, where you want to automatically inject a document's content into the prompt when the user references it.
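Here's a minimal sketch of document mentions built on the two URIs from this lesson. The @name mention syntax, the prompt layout, the sample documents, and the read_resource function are all assumptions. In particular, read_resource is a local stand-in for a real client call to your server.

```python
import re

# Assumption: placeholder documents standing in for the server's data.
DOCS = {"report.md": "Sample report text.", "plan.md": "Sample plan text."}

# Assumption: mentions look like @name; trailing punctuation is excluded.
MENTION = re.compile(r"@([\w.-]*\w)")


# Hypothetical stand-in for a client reading a resource from the server.
def read_resource(uri: str):
    if uri == "docs://documents":
        return list(DOCS)
    return DOCS[uri.removeprefix("docs://documents/")]


def build_prompt(query: str) -> str:
    """Prepend the content of each mentioned document to the query."""
    # The direct resource tells us which mentions are real documents.
    known = set(read_resource("docs://documents"))
    sections = []
    # dict.fromkeys removes repeated mentions while keeping their order.
    for doc_id in dict.fromkeys(MENTION.findall(query)):
        if doc_id in known:
            # The templated resource supplies the document's content.
            text = read_resource(f"docs://documents/{doc_id}")
            sections.append(f"Document {doc_id}:\n{text}")
    return "\n\n".join(sections + [query])


prompt = build_prompt("What does @report.md say?")
print(prompt)
```

Checking mentions against the document list first means an unknown name is skipped instead of triggering a failed read.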