Building an MCP server is much simpler with the official MCP Python SDK. Instead of writing a JSON schema for each tool by hand, you define tools as decorated functions and let the SDK generate the schemas.

Figure: Our MCP server's read and update tools connected to four files: document.pdf, spreadsheet.xlsx, report.txt and spec.md.

In this example, we're creating an MCP server that manages document operations. The server will have two main tools: one to read document contents and another to update them. All documents exist in memory as a simple dictionary where keys are document IDs and values are the content strings.

MCP Python SDK Benefits

The MCP project provides official SDKs for building servers and clients across multiple programming languages. Using the Python SDK offers several advantages:

  • Creates MCP servers with minimal boilerplate code
  • Automatically generates JSON schemas from Python function signatures
  • Simplifies tool definition through decorators
  • Validates argument types and reports tool errors back to the client

Defining a tool with the SDK takes very little code. The @mcp.tool decorator reads the function's type hints and field descriptions and builds the tool schema that Claude uses to understand and call the tool.
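To get a feel for how a decorator can turn a signature into a schema, here is a minimal sketch using only the standard library. It is a toy, not the SDK's implementation (the SDK relies on pydantic). The names toy_tool, Param, JSON_TYPES and count_words are hypothetical, and the sketch assumes every parameter is required and has a simple type.

```python
import inspect
import json
from typing import get_type_hints


class Param:
    """Hypothetical stand-in for pydantic's Field: only carries a description."""

    def __init__(self, description):
        self.description = description


# Assumption: only these four simple types are supported.
JSON_TYPES = {str: "string", int: "integer", float: "number", bool: "boolean"}


def toy_tool(name, description):
    """Hypothetical decorator that attaches a schema built from the signature."""

    def decorator(fn):
        hints = get_type_hints(fn)
        properties = {}
        for param in inspect.signature(fn).parameters.values():
            # The type hint supplies the JSON type...
            prop = {"type": JSON_TYPES[hints[param.name]]}
            # ...and the Param default supplies the description.
            if isinstance(param.default, Param):
                prop["description"] = param.default.description
            properties[param.name] = prop

        fn.tool_schema = {
            "name": name,
            "description": description,
            "inputSchema": {
                "type": "object",
                "properties": properties,
                "required": list(properties),  # Assumption: all are required.
            },
        }
        return fn

    return decorator


@toy_tool(name="count_words", description="Count the words in a piece of text.")
def count_words(text: str = Param("Text to count")):
    return len(text.split())


print(json.dumps(count_words.tool_schema, indent=2))
```

Because the schema is derived from the function, renaming a parameter or changing its type updates the schema as well.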

Setting Up the Server

This course uses version 1 of the MCP Python SDK. The import below fails on version 2, which renamed FastMCP. If you set up the project yourself, keep the SDK below version 2:

bash
uv add "mcp[cli]<2"

With pip, the same pin is pip install "mcp[cli]<2".
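If you are not sure which version is installed, a quick check like this sketch can confirm the pin took effect. The helpers is_supported and check_sdk are hypothetical, and the check assumes the version string begins with the major version number.

```python
from importlib.metadata import PackageNotFoundError, version


def is_supported(version_string: str) -> bool:
    """Hypothetical helper: True when the major version is below 2."""
    # Assumption: the string starts with the major number, as in "1.2.0".
    major = int(version_string.split(".")[0])
    return major < 2


def check_sdk() -> str:
    """Hypothetical helper: describe the installed mcp package."""
    try:
        installed = version("mcp")
    except PackageNotFoundError:
        return "mcp is not installed"
    if is_supported(installed):
        return f"mcp {installed} matches the pin"
    return f"mcp {installed} is too new for this course"


print(check_sdk())
```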

The basic server setup requires just a few lines:

python
from mcp.server.fastmcp import FastMCP
from pydantic import Field

# Create the server; log_level="ERROR" suppresses routine log output
mcp = FastMCP("DocumentMCP", log_level="ERROR")

# In-memory document store: document ID -> content
docs = {
    "deposition.md": "This deposition covers the testimony of Angela Smith, P.E.",
    "report.pdf": "The report details the state of a 20m condenser tower.",
    "financials.docx": "These financials outline the project's budget and expenditures.",
    "outlook.pdf": "This document presents the projected future performance of the system.",
    "plan.md": "The plan outlines the steps for the project's implementation.",
    "spec.txt": "These specifications define the technical requirements for the equipment.",
}

Implementing the Read Tool

The first tool allows Claude to read document contents by providing a document ID:

python
@mcp.tool(
    name="read_doc_contents",
    description="Read the contents of a document and return it as a string."
)
def read_document(
    doc_id: str = Field(description="Id of the document to read")
):
    # Reject unknown IDs with a message that names the missing document
    if doc_id not in docs:
        raise ValueError(f"Doc with id {doc_id} not found")

    return docs[doc_id]

The tool definition includes:

  • A clear name that describes the action
  • A description explaining what the tool does
  • Typed parameters with field descriptions
  • Error handling for invalid document IDs
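Raising a ValueError is useful because the failure reaches Claude as a tool result rather than stopping the server. This sketch imitates that flow without the SDK. The call_tool wrapper is hypothetical and only approximates what the SDK does; the content and isError keys follow the shape of an MCP tool result, and the exact error text the SDK produces may differ.

```python
docs = {"plan.md": "The plan outlines the steps for the project's implementation."}


def read_document(doc_id: str):
    if doc_id not in docs:
        raise ValueError(f"Doc with id {doc_id} not found")
    return docs[doc_id]


def call_tool(fn, arguments):
    """Hypothetical wrapper: run a tool and package the outcome as a result."""
    try:
        text, is_error = fn(**arguments), False
    except Exception as exc:
        # The exception message becomes the text the model gets to read.
        text, is_error = str(exc), True
    return {"content": [{"type": "text", "text": text}], "isError": is_error}


found = call_tool(read_document, {"doc_id": "plan.md"})
missing = call_tool(read_document, {"doc_id": "notes.md"})  # Hypothetical unknown ID.

print(missing["isError"])             # True
print(missing["content"][0]["text"])  # Doc with id notes.md not found
```

A message that names the bad ID gives Claude enough information to retry with a different one.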

Implementing the Edit Tool

The second tool performs simple find-and-replace operations on document content:

python
@mcp.tool(
    name="edit_document",
    description="Edit a document by replacing a string in the document's content with a new string."
)
def edit_document(
    doc_id: str = Field(description="Id of the document that will be edited"),
    old_str: str = Field(description="The text to replace. Must match exactly, including whitespace."),
    new_str: str = Field(description="The new text to insert in place of the old text.")
):
    if doc_id not in docs:
        raise ValueError(f"Doc with id {doc_id} not found")

    # Strings are immutable, so store the edited copy back under the same ID
    docs[doc_id] = docs[doc_id].replace(old_str, new_str)

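This tool takes three parameters: the document ID, the text to find, and the replacement text. For simplicity, the implementation uses Python's built-in str.replace() method, which replaces every occurrence of the text and leaves the document unchanged, without raising an error, when there is no match.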
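A plain replace() call gives Claude no signal when nothing matched or when several places changed at once. One possible stricter variant, sketched here without the decorator, requires exactly one match and returns a confirmation. The name edit_document_strict and the single-match rule are assumptions for illustration, not part of the course's server.

```python
docs = {"report.pdf": "The report details the state of a 20m condenser tower."}


def edit_document_strict(doc_id: str, old_str: str, new_str: str) -> str:
    """Hypothetical variant that fails loudly on missing or ambiguous matches."""
    if doc_id not in docs:
        raise ValueError(f"Doc with id {doc_id} not found")
    if not old_str:
        raise ValueError("old_str must not be empty")

    # Assumption: an edit should touch exactly one place in the document.
    matches = docs[doc_id].count(old_str)
    if matches == 0:
        raise ValueError(f"Text to replace was not found in {doc_id}")
    if matches > 1:
        raise ValueError(f"Text to replace appears {matches} times in {doc_id}")

    docs[doc_id] = docs[doc_id].replace(old_str, new_str)
    return f"Updated {doc_id}"


print(edit_document_strict("report.pdf", "20m", "25m"))  # Updated report.pdf
print(docs["report.pdf"])  # The report details the state of a 25m condenser tower.
```

The trade-off is that replacing a repeated phrase now takes several calls, each with enough surrounding text to make the match unique.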

Key Implementation Details

When defining tools with the MCP SDK, remember these important points:

  • Import Field from pydantic to add parameter descriptions
  • Use type hints to specify parameter types
  • Include error handling for edge cases
  • Write clear, descriptive tool names and descriptions
  • Let the SDK convert your function signature into the JSON schema instead of writing one yourself

Compared with writing JSON schemas by hand, the MCP Python SDK makes tools much quicker to create. What used to require dozens of lines of schema definition now fits in a short decorated Python function.
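For comparison, this sketch shows roughly what a hand-written definition of the edit tool would look like, plus a check that it still agrees with the function. The edit_tool and schema_matches names are hypothetical, and the schema the SDK generates may include extra fields, such as titles.

```python
import inspect

# Hand-written definition: every parameter is repeated outside the function.
edit_tool = {
    "name": "edit_document",
    "description": "Edit a document by replacing a string in its content with a new string.",
    "inputSchema": {
        "type": "object",
        "properties": {
            "doc_id": {
                "type": "string",
                "description": "Id of the document that will be edited",
            },
            "old_str": {
                "type": "string",
                "description": "The text to replace. Must match exactly, including whitespace.",
            },
            "new_str": {
                "type": "string",
                "description": "The new text to insert in place of the old text.",
            },
        },
        "required": ["doc_id", "old_str", "new_str"],
    },
}


def edit_document(doc_id: str, old_str: str, new_str: str):
    """Body omitted: only the signature matters for this comparison."""


def schema_matches(tool, fn) -> bool:
    """Hypothetical check: schema properties and parameter names must agree."""
    return set(tool["inputSchema"]["properties"]) == set(inspect.signature(fn).parameters)


print(schema_matches(edit_tool, edit_document))  # True
```

With a hand-written schema, keeping the two in sync is your job; with the decorator there is only one definition to maintain.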

The @mcp.tool decorator and its signature-based schema generation come from the MCP Python SDK. The Claude Agent SDK provides a separate @tool decorator for defining custom tools, and it expects an explicit input_schema argument rather than pydantic Field annotations on the function signature.

In Python, that schema takes one of two forms. The first is a dict mapping parameter names to types, like {"latitude": float}, which the Agent SDK converts to JSON Schema for you. The second is a full JSON Schema dict, for when you need enums, ranges, optional fields, or nested objects. When you read tool code elsewhere, check which SDK it imports, since the two decorators are easy to confuse.
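As a rough illustration, here are the two input_schema forms as plain dicts. The longitude and units parameters and the expand helper are hypothetical; expand only approximates the conversion the Agent SDK performs and assumes every parameter in the short form is required.

```python
# Short form: parameter names mapped to Python types.
simple_schema = {"latitude": float, "longitude": float}

# Full JSON Schema form: supports ranges, enums and optional fields.
full_schema = {
    "type": "object",
    "properties": {
        "latitude": {"type": "number", "minimum": -90, "maximum": 90},
        "longitude": {"type": "number", "minimum": -180, "maximum": 180},
        "units": {"type": "string", "enum": ["metric", "imperial"]},
    },
    "required": ["latitude", "longitude"],  # "units" is left out, so it is optional.
}

JSON_TYPES = {str: "string", int: "integer", float: "number", bool: "boolean"}


def expand(schema):
    """Hypothetical helper: turn the short form into a JSON Schema object."""
    return {
        "type": "object",
        "properties": {name: {"type": JSON_TYPES[t]} for name, t in schema.items()},
        "required": list(schema),  # Assumption: every parameter is required.
    }


print(expand(simple_schema)["properties"]["latitude"])  # {'type': 'number'}
```

The short form has nowhere to record a range or an allowed set of values, which is why those cases call for the full schema.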