Adding MCP servers to Claude Code

Lesson 60 · 5 min

Claude Code has a built-in MCP client, so you can connect MCP servers to give it capabilities it does not have out of the box. This lets you tailor Claude Code to your own development workflow.

How MCP Integration Works

The Model Context Protocol (MCP) lets Claude Code reach external services through MCP servers. Each server can provide tools, prompts, and resources that extend what Claude can do.

[Figure: Claude Code's MCP client connects to two MCP servers. Each server offers tools, prompts, and resources, and each calls an outside service.]
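To make the three primitives concrete, here is a minimal sketch of how a server might answer when a client asks what it offers. MCP messages use JSON-RPC 2.0, with one list method per primitive. The catalog entries (fetch_ticket, summarize_ticket, tickets://open) and the handle_list function are hypothetical names used only for illustration.

```python
# Hypothetical catalog: one example entry per MCP primitive.
CATALOG = {
    "tools/list": {
        "tools": [{
            "name": "fetch_ticket",
            "description": "Fetch a ticket from an outside service",
            # JSON Schema describing the arguments the tool accepts.
            "inputSchema": {
                "type": "object",
                "properties": {"ticket_id": {"type": "string"}},
                "required": ["ticket_id"],
            },
        }]
    },
    "prompts/list": {"prompts": [{"name": "summarize_ticket"}]},
    "resources/list": {
        "resources": [{"uri": "tickets://open", "name": "open_tickets"}]
    },
}


def handle_list(request: dict) -> dict:
    """Hypothetical handler: answer a JSON-RPC list request from the catalog."""
    reply = {"jsonrpc": "2.0", "id": request["id"]}
    result = CATALOG.get(request["method"])
    if result is None:
        # -32601 is the standard JSON-RPC code for an unknown method.
        reply["error"] = {"code": -32601, "message": "Method not found"}
    else:
        reply["result"] = result
    return reply


response = handle_list({"jsonrpc": "2.0", "id": 1, "method": "tools/list"})
print(response["result"]["tools"][0]["name"])  # prints fetch_ticket
```

A real server would normally rely on an MCP SDK to build these messages rather than writing them by hand.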

In this example, we'll connect Claude Code to a custom MCP server that provides a document conversion tool. The tool lets Claude read PDF and Word documents by converting them to Markdown.

[Figure: The MCP client inside Claude Code connects to our MCP server, which holds the document_path_to_markdown tool.]
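The tool's source is not shown in this lesson, so the following is only a rough sketch of the kind of work it does, not the actual implementation. It relies on the fact that a .docx file is a ZIP archive containing word/document.xml. The sketch covers only headings and plain paragraphs: it skips PDFs and flattens tables into separate lines.

```python
import xml.etree.ElementTree as ET
import zipfile

# XML namespace used by WordprocessingML elements and attributes.
W = "{http://schemas.openxmlformats.org/wordprocessingml/2006/main}"


def docx_to_markdown(file_path: str) -> str:
    """Simplified sketch."""
    if not file_path.lower().endswith(".docx"):
        raise ValueError("this sketch only handles .docx files")

    # The document body lives in word/document.xml inside the archive.
    with zipfile.ZipFile(file_path) as archive:
        root = ET.fromstring(archive.read("word/document.xml"))

    blocks = []
    for para in root.iter(f"{W}p"):
        # A paragraph's text may be split across several text elements.
        text = "".join(node.text or "" for node in para.iter(f"{W}t"))
        if not text:
            continue

        # Assumes English style IDs such as Heading1, Heading2, ...
        style = para.find(f"{W}pPr/{W}pStyle")
        style_id = style.get(f"{W}val", "") if style is not None else ""
        level = style_id[len("Heading"):]
        if style_id.startswith("Heading") and level.isdigit():
            # Markdown supports at most six heading levels.
            text = "#" * min(int(level), 6) + " " + text
        blocks.append(text)

    return "\n\n".join(blocks)
```

A production tool would more likely delegate to a dedicated conversion library so that tables, lists, and PDFs are handled properly.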

Adding an MCP Server to Claude Code

Registering an MCP server takes a single command. First, stop any running Claude Code session, then run claude mcp add:

bash
claude mcp add documents uv run main.py

This command takes two pieces of information:

  • The server name, which can be anything you want ("documents" in this case)
  • The command that starts your MCP server ("uv run main.py" in this case)
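It can help to see how those pieces separate: the first word is the name, the next is the program to launch, and the rest are passed to that program. The sketch below mimics that split with a hypothetical split_mcp_add helper. It is an illustration that ignores options, not Claude Code's actual parser.

```python
import shlex


def split_mcp_add(line: str) -> dict:
    """Hypothetical helper: split a 'claude mcp add' line with no options."""
    tokens = shlex.split(line)  # Respects shell quoting rules.
    if tokens[:3] != ["claude", "mcp", "add"]:
        raise ValueError("expected a 'claude mcp add' command")

    # First the server name, then the executable, then its arguments.
    name, command, *args = tokens[3:]
    return {name: {"command": command, "args": args}}


entry = split_mcp_add("claude mcp add documents uv run main.py")
print(entry)  # {'documents': {'command': 'uv', 'args': ['run', 'main.py']}}
```

If the start command has flags of its own, put -- between the server name and the command so those flags are passed to your server instead of being read as options to claude mcp add.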

After adding the server, start Claude Code again. It runs the command you registered and connects to the server automatically.
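For a locally launched server, that connection is a short exchange of newline-delimited JSON-RPC messages over standard input and output. Here is a minimal sketch of the server side, driven by an in-memory stream instead of a real client. It follows the 2026-07-28 revision of MCP, where each request carries its protocol version and client capabilities in _meta instead of using an initialize handshake. The serve function and the client and server version strings are the sketch's own, the tool's arguments are left out of its schema, the server does not check the client's protocol version, and it leaves out server/discover, which every server must implement.

```python
import io
import json

# The lesson doesn't show the tool's arguments, so none are listed here.
TOOL = {
    "name": "document_path_to_markdown",
    "inputSchema": {
        "type": "object",
    },
}


def serve(stdin, stdout) -> None:
    """Hypothetical loop: read one JSON message per line and answer requests."""
    for line in stdin:
        message = json.loads(line)
        if "id" not in message:
            continue  # Notifications carry no id and get no reply.

        reply = {"jsonrpc": "2.0", "id": message["id"]}
        if message["method"] == "tools/list":
            # Simplification: accept whatever version the client sends.
            reply["result"] = {
                "resultType": "complete",
                "tools": [TOOL],
                "_meta": {
                    "io.modelcontextprotocol/serverInfo": {
                        "name": "documents",
                        "version": "0.1.0",
                    },
                },
            }
        else:
            reply["error"] = {"code": -32601, "message": "Method not found"}
        stdout.write(json.dumps(reply) + "\n")
        stdout.flush()


# Simulated client: ask which tools exist, with version and capabilities in _meta.
client_messages = [
    {"jsonrpc": "2.0", "id": 1, "method": "tools/list",
     "params": {"_meta": {
         "io.modelcontextprotocol/protocolVersion": "2026-07-28",
         "io.modelcontextprotocol/clientCapabilities": {},
         "io.modelcontextprotocol/clientInfo": {"name": "demo-client", "version": "0.1.0"}}}},
]
incoming = io.StringIO("".join(json.dumps(m) + "\n" for m in client_messages))
outgoing = io.StringIO()
serve(incoming, outgoing)

replies = [json.loads(line) for line in outgoing.getvalue().splitlines()]
print(len(replies))  # prints 1, the reply to tools/list
```

To check the real connection, run claude mcp list in your terminal or type /mcp inside a Claude Code session.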

Testing the Integration

Once connected, Claude can use the tools your MCP server provides. In our example, we ask Claude to convert a document to Markdown, and it calls our document conversion tool without being told which tool to use.

[Figure: Claude Code runs the MCP tool document_path_to_markdown on mcp_docs.docx, returning Markdown with a primitives table.]

The tool returns the document's content as Markdown, showing how an MCP server can add a new capability to Claude Code.
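Behind the scenes, the client sends a tools/call request naming the tool and its arguments, and the server wraps the output in a list of content items. The sketch below shows that round trip under some assumptions: the converter is a stub that returns placeholder text, and the file_path argument and handle_tool_call function are hypothetical names.

```python
def convert_stub(file_path: str) -> str:
    """Stand-in for the real converter; returns placeholder Markdown."""
    if not file_path.endswith((".pdf", ".docx")):
        raise ValueError(f"unsupported file type: {file_path}")
    return f"# Converted {file_path}"


TOOLS = {"document_path_to_markdown": convert_stub}


def handle_tool_call(request: dict) -> dict:
    """Hypothetical handler for a JSON-RPC tools/call request."""
    reply = {"jsonrpc": "2.0", "id": request["id"]}
    params = request["params"]
    tool = TOOLS.get(params["name"])
    if tool is None:
        # An unknown tool name is reported as a protocol-level error.
        reply["error"] = {"code": -32602, "message": "Unknown tool"}
        return reply

    try:
        text, is_error = tool(**params.get("arguments", {})), False
    except Exception as exc:
        # A failure inside the tool is returned as a result with isError set.
        text, is_error = str(exc), True

    reply["result"] = {
        "content": [{"type": "text", "text": text}],
        "isError": is_error,
    }
    return reply


response = handle_tool_call({
    "jsonrpc": "2.0",
    "id": 1,
    "method": "tools/call",
    "params": {
        "name": "document_path_to_markdown",
        "arguments": {"file_path": "mcp_docs.docx"},  # Assumed argument name.
    },
})
print(response["result"]["content"][0]["text"])  # prints # Converted mcp_docs.docx
```

Returning tool failures as ordinary results lets Claude read the error message and try again, for example with a corrected path.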

You don't have to build every server yourself. Many existing MCP servers can plug into your development workflow:

[Figure: Extending Claude with MCP, a table of six MCP servers and what each one lets Claude do, listed below.]

  • sentry-mcp - Lets Claude discover and fix bugs logged in Sentry
  • playwright-mcp - Gives Claude browser automation capabilities for testing and troubleshooting
  • figma-context-mcp - Exposes Figma designs to Claude
  • mcp-atlassian - Allows Claude to access Confluence and Jira
  • firecrawl-mcp-server - Adds web scraping capabilities to Claude
  • slack-mcp - Allows Claude to post messages or reply to specific threads

Building Your Custom Workflow

MCP is most useful when you combine several servers that match your development needs. For example, you might set up:

  • A Sentry server to fetch production error details
  • A Jira server to read ticket requirements
  • A Slack server to notify your team when work is complete
  • Custom servers for your specific tools and processes
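One way to share a setup like this with your team is a project-level .mcp.json file, which lists servers under an mcpServers key. The sketch below assembles such a file. The server_entry helper, the your-...-server commands, and the token variable names are placeholders, so check each server's documentation for its real launch command and credentials.

```python
import json


def server_entry(command: str, *args: str, token_var: str = "") -> dict:
    """Hypothetical helper: build one locally launched server entry."""
    entry = {"command": command, "args": list(args)}
    if token_var:
        # Reference the variable by name so no secret is written to the file.
        entry["env"] = {token_var: "${" + token_var + "}"}
    return entry


config = {
    "mcpServers": {
        # Placeholder commands and variable names, not real packages.
        "sentry": server_entry("your-sentry-server", token_var="SENTRY_TOKEN"),
        "jira": server_entry("your-jira-server", token_var="JIRA_TOKEN"),
        "slack": server_entry("your-slack-server", token_var="SLACK_TOKEN"),
        # The custom server from this lesson.
        "documents": server_entry("uv", "run", "main.py"),
    }
}

# Save this text as .mcp.json in the project root.
config_text = json.dumps(config, indent=2)
print(config_text)
```

The ${VAR} form assumes your Claude Code version expands environment variables in .mcp.json, which keeps tokens out of version control.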

Mixing and matching servers lets you adapt Claude Code to different development environments and workflows. Take some time to list the external services and tools you use regularly; there's likely an MCP server that can integrate them with Claude Code.