Extended thinking is a feature that gives Claude time to reason through complex problems before generating a final response. Think of it as Claude's internal monologue: you can see how it approaches your problem step by step.

[Figure: A Claude chat about closing JSON delimiters, with callouts labeling "User Query", "Thinking / Reasoning" and "Response".]

How Extended Thinking Works

When you enable extended thinking, Claude's response includes two parts instead of one:

  • Reasoning Content Part - Claude's internal thinking process
  • Text Part - The final response you actually wanted

[Figure: With thinking enabled, our server sends "Write a short guide on recursion" and Claude returns its reasoning, then the final text.]

The reasoning content shows you how Claude breaks down your problem, what it considers, and how it arrives at its final answer. When a complex task goes wrong, this lets you find the step where the reasoning went off track instead of guessing from the output alone.
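
Your code usually needs the two parts separately: the text for the user and the reasoning for your logs. Here is a minimal sketch, assuming the assistant message holds a content list whose parts are keyed by reasoningContent or text. The helper name split_response and the sample message are hypothetical.

```python
def split_response(message):
    """Hypothetical helper: return (reasoning, text) from an assistant message."""
    reasoning, text = [], []
    # Assumption: each content part is a dict keyed by its type.
    for part in message["content"]:
        if "reasoningContent" in part:
            # A reasoning part may carry no readable text, so look it up defensively.
            readable = part["reasoningContent"].get("reasoningText", {}).get("text")
            if readable:
                reasoning.append(readable)
        elif "text" in part:
            text.append(part["text"])
    return "\n".join(reasoning), "\n".join(text)


# Made-up message for illustration, not real model output.
sample = {
    "role": "assistant",
    "content": [
        {"reasoningContent": {"reasoningText": {"text": "Start with the base case."}}},
        {"text": "Recursion is when a function calls itself."},
    ],
}

reasoning, answer = split_response(sample)
print(reasoning)  # Start with the base case.
print(answer)     # Recursion is when a function calls itself.
```

Looping over the parts, rather than reading content[0], keeps the code working whether or not a reasoning part comes first.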

Trade-offs to Consider

Extended thinking comes with clear benefits and costs:

  • Better accuracy on complex tasks
  • Higher cost - you pay for all thinking tokens
  • Increased latency - thinking takes time
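
To see how quickly the cost side grows, here is a rough sketch that bills thinking tokens at the output rate. The function name, token counts, and per-million-token prices are all hypothetical placeholders, so substitute your model's actual pricing.

```python
def request_cost(input_tokens, text_tokens, thinking_tokens, input_price, output_price):
    """Hypothetical helper: estimate cost, with prices given per million tokens."""
    # Assumption: thinking tokens are charged at the same rate as output text.
    output_tokens = text_tokens + thinking_tokens
    return (input_tokens * input_price + output_tokens * output_price) / 1_000_000


# Placeholder prices and token counts, not real figures.
without_thinking = request_cost(1000, 500, 0, input_price=2.0, output_price=10.0)
with_thinking = request_cost(1000, 500, 2000, input_price=2.0, output_price=10.0)
print(without_thinking)  # 0.007
print(with_thinking)     # 0.027
```

With these placeholder numbers, a visible answer of the same length costs almost four times as much once 2,000 thinking tokens are added.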

Let your evaluations make the decision. If you've already optimized your prompt but still aren't getting the accuracy you need, extended thinking becomes worth considering.

The Signature System

One important detail you'll notice immediately is the cryptographic signature attached to reasoning content:

[Figure: Assistant message JSON. Inside reasoningText, a highlighted "signature" field sits beside the thinking "text" field.]

This signature makes any change to the thinking text detectable. When you include Claude's previous reasoning in a follow-up request, the signature is used to verify that the content hasn't been tampered with, which prevents the safety issues that could come from feeding Claude modified reasoning.
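
In practice, this means sending the assistant message back exactly as you received it. A minimal sketch, assuming messages are role/content dictionaries; add_follow_up, the message contents, and the signature value are hypothetical.

```python
import copy


def add_follow_up(messages, assistant_message, user_text):
    """Hypothetical helper: return a new history ending in a follow-up question."""
    # Copy the whole message so the reasoning text and its signature stay paired,
    # even if other code later edits the original for display.
    return messages + [
        copy.deepcopy(assistant_message),
        {"role": "user", "content": [{"text": user_text}]},
    ]


history = [{"role": "user", "content": [{"text": "Write a short guide on recursion"}]}]
reply = {
    "role": "assistant",
    "content": [
        {"reasoningContent": {"reasoningText": {
            "text": "Start with the base case.",
            "signature": "placeholder-signature",  # not a real signature
        }}},
        {"text": "Recursion is when a function calls itself."},
    ],
}

history = add_follow_up(history, reply, "Now add an example.")
```

If you trim or reformat the reasoning for display, do it on a separate copy and keep the stored history untouched.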

Redacted Content

Sometimes Claude's thinking gets flagged by safety systems. When this happens, you'll receive a redactedContent field instead of readable thinking text:

[Figure: Assistant message with redactedContent highlighted inside reasoningContent as an encrypted byte string, plus a text part.]

The redacted content is encrypted but still functional: you can't read it as a developer, but you can pass it back to Claude unchanged in follow-up requests without losing context.
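
Code that displays or logs reasoning has to handle this case without crashing. One possible approach, assuming redactedContent arrives as bytes inside reasoningContent; describe_parts and the sample message are hypothetical.

```python
def describe_parts(message):
    """Hypothetical helper: one log line per part, without changing the message."""
    lines = []
    for part in message["content"]:
        reasoning = part.get("reasoningContent")
        if reasoning is None:
            lines.append("text: " + part.get("text", ""))
        elif "redactedContent" in reasoning:
            # Assumption: the encrypted payload is bytes. Log its size only.
            size = len(reasoning["redactedContent"])
            lines.append(f"reasoning: [redacted, {size} bytes]")
        else:
            lines.append("reasoning: " + reasoning["reasoningText"]["text"])
    return lines


# Made-up message; the payload stands in for real encrypted bytes.
redacted = {
    "role": "assistant",
    "content": [
        {"reasoningContent": {"redactedContent": b"\x00\x01\x02\x03"}},
        {"text": "Here is the answer."},
    ],
}

for line in describe_parts(redacted):
    print(line)
# reasoning: [redacted, 4 bytes]
# text: Here is the answer.
```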

Implementation

On current Claude models, such as Claude Opus 5 and Claude Sonnet 5, thinking runs as adaptive thinking and is on by default: Claude decides how much reasoning each request needs, with no token budget to manage. These models omit the reasoning text unless you ask for it, so set display to "summarized" to get a readable summary:

python
additional_model_fields = {}  # skip this line if your chat function already defines it
additional_model_fields["thinking"] = {
    "type": "adaptive",
    "display": "summarized"
}

With adaptive thinking on, simple questions often come back quickly while harder ones get more reasoning time. To guide how much Claude thinks, you can combine adaptive thinking with the effort parameter. The effort level acts as soft guidance for Claude's thinking allocation, and it takes the place of the manual token budget you would otherwise manage.
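
Here is a sketch of the two settings together. It assumes effort is sent under an output_config key and accepts levels such as "low", "medium", and "high"; check both against the documentation for your model. The helper name adaptive_fields is hypothetical.

```python
def adaptive_fields(effort=None):
    """Hypothetical helper: build additional model fields for adaptive thinking."""
    fields = {"thinking": {"type": "adaptive", "display": "summarized"}}
    if effort is not None:
        # Assumption: effort sits under "output_config", next to "thinking".
        fields["output_config"] = {"effort": effort}
    return fields


default_fields = adaptive_fields()      # no effort sent, so the model default applies
quick_fields = adaptive_fields("low")   # nudge Claude toward less thinking
```

Because effort is soft guidance rather than a hard cap, compare levels with your evaluations instead of assuming each one maps to a fixed token count.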

If you've used extended thinking before, note that the manual configuration (thinking.type: "enabled" with budget_tokens) is being phased out. It is deprecated on Claude Opus 4.6 and Claude Sonnet 4.6. Claude Opus 4.7 and later models, including Claude Opus 5 and Claude Sonnet 5, do not support it and reject such requests with a 400 error. Use thinking.type: "adaptive" with the effort parameter instead.
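
If you have existing code that builds the manual configuration, a small migration step might look like this. The helper name to_adaptive is hypothetical, and placing effort under output_config is an assumption to verify for your model.

```python
def to_adaptive(fields, effort):
    """Hypothetical helper: replace a manual thinking budget with adaptive thinking."""
    migrated = dict(fields)  # shallow copy, so the caller's dict is left as is
    if migrated.get("thinking", {}).get("type") == "enabled":
        # Replacing the whole entry also drops budget_tokens.
        migrated["thinking"] = {"type": "adaptive", "display": "summarized"}
        # Assumption: effort sits under "output_config".
        migrated["output_config"] = {"effort": effort}
    return migrated


old_fields = {"thinking": {"type": "enabled", "budget_tokens": 2048}}
new_fields = to_adaptive(old_fields, effort="medium")
```

The caller passes the effort level explicitly because this sketch makes no attempt to translate a token budget into an effort level.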

Models without adaptive thinking

The Claude 4.5 models (Claude Haiku 4.5, Claude Sonnet 4.5, and Claude Opus 4.5) and earlier models do not support adaptive thinking. On those models you enable extended thinking with a manual token budget:

python
thinking_budget = 1024  # the minimum allowed budget
additional_model_fields["thinking"] = {
    "type": "enabled",
    "budget_tokens": thinking_budget
}

The thinking_budget value caps how many tokens Claude can spend on reasoning. The minimum is 1024 tokens, and complex problems may need more. As with any other setting, use your evaluations to find the right budget for your use case.
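
One simple way to search for a budget is to try candidates from smallest to largest and stop at the first one that meets your accuracy target. In this sketch, smallest_passing_budget and the evaluate callback are hypothetical, and the scores are placeholders standing in for a real evaluation run.

```python
MIN_BUDGET = 1024


def smallest_passing_budget(candidates, evaluate, target_accuracy):
    """Hypothetical helper: return the lowest budget that meets the target, or None."""
    for budget in sorted(candidates):
        if budget < MIN_BUDGET:
            raise ValueError(f"budget_tokens must be at least {MIN_BUDGET}")
        fields = {"thinking": {"type": "enabled", "budget_tokens": budget}}
        # Assumption: evaluate runs your eval suite and returns accuracy in [0, 1].
        if evaluate(fields) >= target_accuracy:
            return budget
    return None


# Placeholder scores, not measured results.
fake_scores = {1024: 0.70, 2048: 0.82, 4096: 0.91}
best = smallest_passing_budget(
    fake_scores,
    evaluate=lambda fields: fake_scores[fields["thinking"]["budget_tokens"]],
    target_accuracy=0.80,
)
print(best)  # 2048
```

A result of None tells you that none of the budgets you tried reached the target.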

Here's how the updated chat function looks:

python
def chat(
    messages,
    system=None,
    temperature=1.0,
    stop_sequences=[],
    tools=None,
    tool_choice="auto",
    text_editor=None,
    thinking=False,
    thinking_budget=1024
):
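
The signature alone doesn't show where the two thinking parameters end up. Here is a minimal sketch of that wiring, assuming the Amazon Bedrock Converse request shape (modelId, inferenceConfig, additionalModelRequestFields). The build_request helper, its max_tokens parameter, and the model ID are hypothetical, and tool handling is left out.

```python
def build_request(model_id, messages, temperature=1.0, thinking=False,
                  thinking_budget=1024, max_tokens=4096):
    """Hypothetical helper: keyword arguments for a Converse-style call."""
    inference_config = {"maxTokens": max_tokens}
    additional_model_fields = {}

    if thinking:
        # Thinking counts toward max_tokens, so leave room for the final text.
        if thinking_budget >= max_tokens:
            raise ValueError("thinking_budget must be less than max_tokens")
        additional_model_fields["thinking"] = {
            "type": "enabled",
            "budget_tokens": thinking_budget,
        }
    else:
        # Assumption: a custom temperature is only sent when thinking is off.
        inference_config["temperature"] = temperature

    request = {
        "modelId": model_id,
        "messages": messages,
        "inferenceConfig": inference_config,
    }
    if additional_model_fields:
        request["additionalModelRequestFields"] = additional_model_fields
    return request


request = build_request(
    "your-model-id",  # placeholder
    [{"role": "user", "content": [{"text": "Write a short guide on recursion"}]}],
    thinking=True,
)
```

With a boto3 bedrock-runtime client, you would then send it with client.converse(**request).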

Testing Your Implementation

When building applications that use extended thinking, test both normal reasoning content and redacted content. A special test string forces Claude to return redacted content, which lets you confirm that your code handles both cases.
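
You can also cover these cases offline with hand-written fixtures before making any live calls. A minimal sketch, assuming the same reasoningContent shapes shown in this lesson; reasoning_kind and the fixtures are hypothetical.

```python
def reasoning_kind(message):
    """Hypothetical helper: classify reasoning as readable, redacted, or none."""
    kinds = set()
    for part in message["content"]:
        reasoning = part.get("reasoningContent")
        if reasoning is not None:
            kinds.add("redacted" if "redactedContent" in reasoning else "readable")
    # Report redaction first, since that is the case display code must guard against.
    if "redacted" in kinds:
        return "redacted"
    return "readable" if kinds else "none"


# Hand-written fixtures, keyed by the classification each should produce.
answer = {"text": "Done."}
fixtures = {
    "readable": [{"reasoningContent": {"reasoningText": {"text": "Step 1."}}}, answer],
    "redacted": [{"reasoningContent": {"redactedContent": b"\x00"}}, answer],
    "none": [answer],
}

for expected, content in fixtures.items():
    assert reasoning_kind({"content": content}) == expected
```

Fixtures only check your parsing, so still run the live test string to confirm the real payload matches what you assumed.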

The most important takeaway is that the decision to use extended thinking should be data-driven. Run your evaluations first, optimize your prompts, and only then consider extended thinking if a complex task still needs more accuracy. That discipline rests on a simple habit: decide what good looks like before you reach for more capability. When you know the accuracy your task needs, you can tell whether extended thinking earns its cost instead of guessing.
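
That habit can be written down as a simple rule. This is one possible version, not a standard formula: the function name, the max_cost_ratio threshold, and the evaluation numbers are all hypothetical.

```python
def thinking_earns_its_cost(baseline, thinking, target_accuracy, max_cost_ratio):
    """Hypothetical rule: compare eval results with thinking off and on."""
    if baseline["accuracy"] >= target_accuracy:
        return False  # the optimized prompt is already good enough
    if thinking["accuracy"] < target_accuracy:
        return False  # thinking costs more and still misses the target
    # Assumption: you set an upper limit on extra spend before running the evals.
    return thinking["cost"] <= baseline["cost"] * max_cost_ratio


# Placeholder evaluation results, not measured data.
baseline = {"accuracy": 0.78, "cost": 1.0}
thinking = {"accuracy": 0.90, "cost": 2.5}
print(thinking_earns_its_cost(baseline, thinking, 0.85, max_cost_ratio=3.0))  # True
```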

Practice: run adaptive thinking yourself

Adaptive thinking is easiest to understand by watching it make decisions. In the code where you have been building the chat function, turn it on:

python
additional_model_fields["thinking"] = {
    "type": "adaptive",
    "display": "summarized"
}

Now send two requests through this same configuration. First ask a quick factual question you already know the answer to. Then ask a genuinely hard one, like a multi-step analysis problem from your own work. If you are working on a model that does not support adaptive thinking, enable thinking with the manual budget_tokens configuration from the section above and run the same two requests.
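
As a starting point, here is a sketch that sends both prompts with identical settings. It assumes a client with a Bedrock Converse-style converse method; run_pair, StubClient, the model ID, and the prompts are hypothetical, and the stub only exists so the example runs offline.

```python
def run_pair(client, model_id, easy_prompt, hard_prompt):
    """Hypothetical helper: send two prompts through one thinking configuration."""
    fields = {"thinking": {"type": "adaptive", "display": "summarized"}}
    responses = {}
    for label, prompt in (("easy", easy_prompt), ("hard", hard_prompt)):
        # Assumption: Converse-style keyword arguments.
        responses[label] = client.converse(
            modelId=model_id,
            messages=[{"role": "user", "content": [{"text": prompt}]}],
            additionalModelRequestFields=fields,
        )
    return responses


class StubClient:
    """Records requests and returns a canned reply instead of calling a model."""

    def __init__(self):
        self.calls = []

    def converse(self, **request):
        self.calls.append(request)
        return {"output": {"message": {"role": "assistant", "content": [{"text": "stub"}]}}}


client = StubClient()
responses = run_pair(
    client,
    "your-model-id",  # placeholder
    "What is the capital of France?",
    "Replace this with a multi-step analysis problem from your own work.",
)
```

To run it for real, swap StubClient() for boto3.client("bedrock-runtime") and use a model ID you have access to. Each prompt starts a fresh conversation, so the first answer cannot influence the second.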

Check what the thinking did

Setting the flag only proves the request was accepted. These checks tell you what the thinking did:

  1. Confirm thinking engaged. Each response should now contain two parts, the reasoning content and the final text, instead of text alone. The one exception is redacted content, which you saw earlier: a redactedContent field means thinking ran but the text is encrypted.
  2. Read the reasoning content. Check that it genuinely reasons about the question you asked rather than restating it. This is the same transparency you will rely on when debugging complex tasks later.
  3. Compare the two requests. The simple question will usually come back quickly with little reasoning, while the hard one gets noticeably more. That difference is adaptive thinking making the allocation decision for you.
  4. Weigh the cost. You pay for every thinking token, so check whether the harder answer is better than what you get without thinking. Your evaluations are the judge of that, and seeing reasoning text appear is no substitute for them.
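
Checks 1, 3, and 4 can be partly automated by pulling a few numbers out of each response. A minimal sketch, assuming a Bedrock Converse-style response with output.message, usage.outputTokens, and metrics.latencyMs; summarize and the sample values are hypothetical.

```python
def summarize(response):
    """Hypothetical helper: numbers for comparing two responses side by side."""
    parts = response["output"]["message"]["content"]
    reasoning = [p["reasoningContent"] for p in parts if "reasoningContent" in p]
    return {
        "thinking_engaged": bool(reasoning),
        "redacted": any("redactedContent" in r for r in reasoning),
        "reasoning_chars": sum(
            len(r.get("reasoningText", {}).get("text", "")) for r in reasoning
        ),
        # Assumption: these usage and metrics keys exist on the response.
        "output_tokens": response["usage"]["outputTokens"],
        "latency_ms": response["metrics"]["latencyMs"],
    }


# Made-up response with placeholder numbers.
hard = {
    "output": {"message": {"content": [
        {"reasoningContent": {"reasoningText": {"text": "Step 1."}}},
        {"text": "Final answer."},
    ]}},
    "usage": {"outputTokens": 900},
    "metrics": {"latencyMs": 7000},
}
summary = summarize(hard)
```

Since you are looking at a summary of the reasoning, output_tokens is a better guide to cost than reasoning_chars. Check 2 still needs you to read the text.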

The behavior worth keeping from this lesson: whenever you enable extended thinking on a new task, read the reasoning content on a few representative requests and re-run your evaluations before deciding the setting stays.