Writing a detailed JSON schema for every structured data extraction task is tedious when working with AI tools. A simple workaround lets you describe the data structure you want directly in your prompt instead of encoding it in a complex schema.

The Flexible Schema Approach

Instead of writing a detailed schema for each extraction task, you create one generic tool called to_json that accepts an object of any shape. The key is to set the input schema to allow additional properties, then spell out the exact fields you need in the prompt itself.

The tool spec for to_json defines an input schema whose "json" entry has type "object" and sets "additionalProperties" to True, so the tool accepts any JSON object.
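
Here is a minimal sketch of such a spec. The surrounding layout (toolSpec, inputSchema, json) assumes the Amazon Bedrock Converse API tool format, and the description text is a hypothetical placeholder.

```python
# Assumption: Amazon Bedrock Converse layout (toolSpec -> inputSchema -> json).
to_json_schema = {
    "toolSpec": {
        "name": "to_json",
        # Hypothetical wording; adjust it to suit your prompts.
        "description": "Accepts a JSON object with the structure requested in the prompt.",
        "inputSchema": {
            "json": {
                # The input must be an object...
                "type": "object",
                # ...but any keys are allowed, since no properties are listed.
                "additionalProperties": True,
            }
        },
    }
}
```

Because the schema names no fields, the same to_json_schema can be reused for every extraction task.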

This approach removes the need to constantly write and maintain large JSON schemas. The results won't be quite as good as with a dedicated schema, because the field names and types live only in the prompt, but you'll still get high-quality JSON output with much less setup work.

How It Works

The process is straightforward:

  • Create a single flexible schema that accepts any object structure
  • In your prompt, specify exactly what data structure you want
  • Tell Claude to call the to_json tool with your specified structure
  • Use tool_choice to force Claude to use your tool
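
The four steps above can be sketched as a single request. This assumes the Amazon Bedrock Converse request format, where forcing a tool is expressed as toolChoice inside toolConfig; build_request, its parameters, the prompt wording, and the model ID are hypothetical.

```python
def build_request(model_id: str, text: str, structure: str) -> dict:
    """Hypothetical helper: assemble arguments in the assumed Converse format."""
    # Step 1: one flexible schema that accepts any object.
    tool = {
        "toolSpec": {
            "name": "to_json",
            "description": "Accepts the JSON object described in the prompt.",
            "inputSchema": {"json": {"type": "object", "additionalProperties": True}},
        }
    }

    # Steps 2 and 3: state the structure and ask for a to_json call.
    prompt = (
        f"Extract key data from the text below.\n\n{text}\n\n"
        f"Then call the to_json tool with this structure:\n{structure}"
    )

    return {
        "modelId": model_id,
        "messages": [{"role": "user", "content": [{"text": prompt}]}],
        "toolConfig": {
            "tools": [tool],
            # Step 4: force the model to call to_json rather than reply in prose.
            "toolChoice": {"tool": {"name": "to_json"}},
        },
    }


# "your-model-id" is a placeholder, not a real model identifier.
request = build_request("your-model-id", "Some article text.", '{"title": str}')
```

With a boto3 bedrock-runtime client, a dictionary like this could be sent as client.converse(**request).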

Setting Up the Prompt

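Be explicit about the structure you want: name each field, give its type, and describe what it should hold. The example below is written as a Python f-string template, so {result["text"]} is replaced with the article text and the doubled braces produce literal braces: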

Analyze the article below and extract key data. Then call the to_json tool.

<article_text>
{result["text"]}
</article_text>

When you call to_json, pass in the following structure:
{{
    "title": str,  # title of the article
    "author": str,  # author of the article
    "topics": List[str],  # list of topics mentioned in the article
}}
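
As a minimal sketch, the template can be filled in with an f-string like this. The contents of result are a hypothetical stand-in for your real article text, and the message layout assumes the Amazon Bedrock Converse format.

```python
# Hypothetical stand-in for the dictionary that holds the article text.
result = {"text": "Example article body goes here."}

# Single braces interpolate a value; doubled braces emit literal { and }.
prompt = f"""Analyze the article below and extract key data. Then call the to_json tool.

<article_text>
{result["text"]}
</article_text>

When you call to_json, pass in the following structure:
{{
    "title": str,  # title of the article
    "author": str,  # author of the article
    "topics": List[str],  # list of topics mentioned in the article
}}"""

# Assumption: Converse-style message with a list of content blocks.
messages = [{"role": "user", "content": [{"text": prompt}]}]
```

The type names (str, List[str]) are plain text for Claude to read; Python never evaluates them, so no typing import is needed.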

Making the API Call

The API call uses the flexible schema and forces tool usage:

python
# chat is a helper function; tool_choice="to_json" forces Claude to call that tool
flexible_result = chat(messages, tools=[to_json_schema], tool_choice="to_json")
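
The extracted data comes back as the input Claude passed to to_json, so you read it from the tool call instead of parsing text. What chat returns depends on how you wrote it; this sketch assumes a raw Amazon Bedrock Converse response. The get_tool_input helper is hypothetical, and the sample response is hand-written for illustration.

```python
def get_tool_input(response: dict, tool_name: str) -> dict:
    """Hypothetical helper: return the input of the first call to tool_name."""
    # Assumption: Converse response layout (output -> message -> content blocks).
    for block in response["output"]["message"]["content"]:
        tool_use = block.get("toolUse")
        if tool_use and tool_use["name"] == tool_name:
            return tool_use["input"]
    raise ValueError(f"No call to {tool_name} found in the response")


# Hand-written placeholder, not real model output.
sample_response = {
    "output": {
        "message": {
            "role": "assistant",
            "content": [
                {
                    "toolUse": {
                        "toolUseId": "placeholder-id",
                        "name": "to_json",
                        "input": {
                            "title": "Example Title",
                            "author": "Example Author",
                            "topics": ["topic one", "topic two"],
                        },
                    }
                }
            ],
        }
    }
}

data = get_tool_input(sample_response, "to_json")
```

Since the flexible schema lists no required fields, it is worth checking that the keys you asked for are present before using them.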

Easy Structure Changes

The real advantage becomes clear when you need to modify your data structure. Instead of rewriting an entire schema, you simply update your prompt. Want to add a field for the number of topics? Just add one line:

python
"num_topics": int,  # number of topics mentioned

That's it: the to_json schema stays exactly the same.
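
If the structure changes often, one option is to keep the fields in a small dictionary and generate that part of the prompt. This is a sketch; render_structure and the fields layout are hypothetical, not part of any library.

```python
def render_structure(fields: dict) -> str:
    """Hypothetical helper: turn {name: (type, note)} into prompt text."""
    lines = [
        f'    "{name}": {type_name},  # {note}'
        for name, (type_name, note) in fields.items()
    ]
    return "{\n" + "\n".join(lines) + "\n}"


fields = {
    "title": ("str", "title of the article"),
    "author": ("str", "author of the article"),
    "topics": ("List[str]", "list of topics mentioned in the article"),
}

# Adding a field changes only the prompt text; the tool schema is untouched.
fields["num_topics"] = ("int", "number of topics mentioned")
structure = render_structure(fields)
```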

When to Use Each Approach

The flexible schema approach works great for:

  • Rapid prototyping and experimentation
  • Simple data extraction tasks
  • Situations where you frequently change data requirements

Stick with dedicated schemas for:

  • Critical production data extraction tasks
  • Complex nested data structures
  • Tasks that need the highest possible accuracy
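
For comparison, a dedicated schema for the same article fields might look like the sketch below. The tool name article_details and the descriptions are hypothetical, and the outer layout assumes the Amazon Bedrock Converse tool format.

```python
# Assumption: Converse tool layout; "article_details" is a hypothetical name.
article_schema = {
    "toolSpec": {
        "name": "article_details",
        "description": "Records key details extracted from an article.",
        "inputSchema": {
            "json": {
                "type": "object",
                # Each field is named, typed, and described in the schema itself.
                "properties": {
                    "title": {"type": "string", "description": "Title of the article"},
                    "author": {"type": "string", "description": "Author of the article"},
                    "topics": {
                        "type": "array",
                        "items": {"type": "string"},
                        "description": "Topics mentioned in the article",
                    },
                },
                # Declare all three fields as mandatory and disallow extra keys.
                "required": ["title", "author", "topics"],
                "additionalProperties": False,
            }
        },
    }
}
```

The extra length buys an explicit, machine-readable contract, but every new field now means editing the schema.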

As a rough rule of thumb, the flexible approach gives you about 90% of the quality for 10% of the setup work, which makes it a good fit for most cases where you need structured data extraction without the overhead of managing schemas.