Building a custom prompt evaluation workflow starts with defining a clear goal and generating test data. In this case, we're building a prompt that helps users write AWS-specific code (Python functions, JSON configurations, or regular expressions) with no extra explanations or formatting.

Setting Up the Goal

The prompt should take a user's task description and return one of three output types:

  • Python code
  • JSON configuration
  • Regular expressions

The key requirement is that responses should contain only the requested code without headers, footers, or explanations.
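
To make that requirement concrete, here is a minimal sketch comparing a compliant response with a non-compliant one. Both sample responses and the `is_valid_python` helper are hypothetical, and checking whether the text parses is only one possible way to spot extra prose.

```python
import ast

# Hypothetical response that meets the requirement: code and nothing else.
clean = 'def get_account_id(arn):\n    return arn.split(":")[4]\n'

# Hypothetical response that breaks it: the same code wrapped in prose.
chatty = (
    "Here is a function that does the job:\n\n"
    + clean
    + "\nLet me know if you need changes!"
)


def is_valid_python(text):
    """Hypothetical helper: True if the whole text parses as Python source."""
    try:
        ast.parse(text)
    except SyntaxError:
        return False
    return True


print(is_valid_python(clean))   # True
print(is_valid_python(chatty))  # False
```

The clean response can be pasted straight into a file, while the chatty one has to be trimmed by hand first.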

[Figure: the goal for the AWS code prompt, shown beside "Prompt v1", which sets a prompt variable to the f-string template quoted below.]

Starting with a simple first version keeps things manageable and gives you a baseline to improve on. The initial prompt template is straightforward: "Please provide a solution to the following task: {task}"
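
In code, that template might be wrapped in a small function so it can be reused for every task. This is a minimal sketch; the function name `build_prompt` is a hypothetical choice, while the template text is the one quoted above.

```python
def build_prompt(task):
    """Hypothetical helper: fill the v1 template with a task description."""
    prompt = f"Please provide a solution to the following task: {task}"
    return prompt


# Example task description, substituted for the {task} placeholder.
print(build_prompt("Create a Python function to extract the AWS account ID from an ARN"))
```

Note that this version says nothing about output format, so it may well produce the headers and explanations the goal rules out. An evaluation is how you would find out.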

Creating Evaluation Datasets

An evaluation dataset contains input examples that you'll feed into your prompt. Each test case gets combined with your prompt and sent to Claude, letting you see how well the prompt performs across different scenarios.

[Figure: a JSON array of objects, each with a "task" key, such as "Create a Python function to extract the AWS account ID from an ARN".]
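
As a rough sketch of how test cases and the prompt fit together, the snippet below parses a small dataset in that shape and builds one request per test case. Only the first task comes from the example above; the wording of the other two and the variable names are illustrative assumptions.

```python
import json

# The second and third tasks are hypothetical examples in the same shape.
raw_dataset = """
[
    {"task": "Create a Python function to extract the AWS account ID from an ARN"},
    {"task": "Write a JSON schema for an EC2 instance configuration"},
    {"task": "Write a regular expression that matches S3 bucket names"}
]
"""

dataset = json.loads(raw_dataset)

# Merge each test case with the v1 template, producing one message list per case.
conversations = [
    [
        {
            "role": "user",
            "content": f"Please provide a solution to the following task: {case['task']}",
        }
    ]
    for case in dataset
]

print(len(conversations))  # 3
```

Each entry in `conversations` would be sent to Claude as a separate request, so every test case yields its own response to inspect.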

You can create datasets in two ways:

  • Write test cases by hand
  • Generate them automatically using Claude

For automatic generation, a faster model like Haiku makes sense, since you're producing multiple test cases and each one is just a short task description.

Generating Test Data with Code

The dataset generation function uses Claude to create realistic test scenarios. Here's the basic structure:

python
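import json

# Assumes add_user_message, add_assistant_message, and chat are defined elsewhere.
def generate_dataset():
    """Ask Claude for test cases and return them as a list of dicts."""
    prompt = """
    Generate 3 AWS-related tasks that require Python, JSON, or Regex solutions.

    Focus on tasks that can be solved by writing a single Python function,
    a single JSON object, or tasks that do not require writing much code.

    Example output:
    [
        {
            "task": "Description of task"
        },
        ...additional
    ]

    Please generate 3 objects.
    """

    messages = []
    add_user_message(messages, prompt)
    # Pre-fill the start of the reply so Claude continues inside a JSON code block
    add_assistant_message(messages, "```json")
    # Stop generating when Claude writes the closing fence
    text = chat(messages, stop_sequences=["```"])
    # Parse the remaining text into a Python list
    return json.loads(text)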

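This approach combines a pre-filled assistant message with a stop sequence to extract clean JSON. The assistant message starts with ```json, so Claude continues as if it were already inside a code block, and generation stops at the closing ```. The returned text is just the content between the two markers, with no surrounding explanation, so it can go straight to json.loads (which raises an error if the JSON is malformed).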
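
The `generate_dataset` function relies on three helpers that aren't defined here. A minimal sketch of what they might look like follows, assuming the Anthropic Python SDK's `client.messages.create` call. The `make_chat` wrapper and the `max_tokens` value are hypothetical choices, and your own helpers may differ.

```python
def add_user_message(messages, text):
    """Append a user turn to the conversation."""
    messages.append({"role": "user", "content": text})


def add_assistant_message(messages, text):
    """Append an assistant turn; as the last message, it acts as a pre-fill."""
    messages.append({"role": "assistant", "content": text})


def make_chat(client, model):
    """Hypothetical factory: bind a client and a model ID into a chat function."""

    def chat(messages, stop_sequences=None):
        params = {
            "model": model,
            "max_tokens": 1000,  # assumed limit, adjust as needed
            "messages": messages,
        }
        # Only send stop_sequences when the caller provides them.
        if stop_sequences:
            params["stop_sequences"] = stop_sequences
        response = client.messages.create(**params)
        # Read the response by block type, because the first block isn't always the answer.
        return "".join(block.text for block in response.content if block.type == "text")

    return chat
```

With the `anthropic` package installed and an API key configured, something like `chat = make_chat(anthropic.Anthropic(), model_id)` would supply the `chat` function, where `model_id` is the ID of the Haiku model you want to use. It's worth confirming in the API documentation that the chosen model accepts pre-filled assistant messages.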

Saving Your Dataset

Once the dataset is generated, save it to a file so you don't regenerate it on every run and each prompt version is tested against the same cases:

python
import json

dataset = generate_dataset()

# Write the test cases to disk, indented so they are easy to review
with open("dataset.json", "w") as f:
    json.dump(dataset, f, indent=2)
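
To actually skip regeneration, later runs need to read that file back. One possible sketch is below; the `load_or_generate_dataset` helper and its shape check are hypothetical additions, and the generator is passed in as an argument so any function that returns a list of test cases will work.

```python
import json
from pathlib import Path


def load_or_generate_dataset(generate, path="dataset.json"):
    """Hypothetical helper: reuse the saved dataset, or create and save it once."""
    file = Path(path)
    if file.exists():
        return json.loads(file.read_text(encoding="utf-8"))

    dataset = generate()
    # Assumed shape check: a list of objects that each have a "task" key.
    if not isinstance(dataset, list) or not all(
        isinstance(case, dict) and "task" in case for case in dataset
    ):
        raise ValueError("expected a list of objects with a 'task' key")

    file.write_text(json.dumps(dataset, indent=2), encoding="utf-8")
    return dataset
```

Calling `load_or_generate_dataset(generate_dataset)` would contact Claude only when dataset.json is missing; deleting the file forces a fresh dataset.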

The generated dataset contains realistic AWS tasks, such as extracting account IDs from ARNs, writing JSON schemas for EC2 configurations, and creating regex patterns for S3 bucket names. Three test cases are enough for initial development, but a production evaluation needs many more examples with greater variety.

You now have a repeatable process for creating evaluation datasets that match your use case. The next steps are running evaluations and measuring prompt performance.