Handling tool use responses

Lesson 24 · 7 min

When Claude decides to use a tool, it returns a structured, multi-part response rather than plain text. To build a reliable tool-enabled application, you need to parse that response correctly and keep the full conversation history intact across requests.

Tool Choice Configuration

Before looking at responses, it helps to know how to control when Claude uses tools. The toolChoice parameter gives you three options:

[Figure: Three toolChoice settings written as JSON ("auto", "any", and "tool" with a name), paired with the behaviors listed below.]

  • auto - Claude decides whether to use a tool (default behavior)
  • any - Claude must use a tool but can choose which one
  • tool - Claude must use the particular tool you specify by name

The third option is especially useful in testing, when you want to guarantee that Claude calls a specific function.
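
Here is a minimal sketch of how the three settings can be written, assuming the Amazon Bedrock Converse API, where toolChoice sits next to the tools list inside toolConfig. The build_tool_config helper and the schema details of the datetime tool are hypothetical, written only for illustration.

```python
def build_tool_config(tools, choice="auto"):
    """Hypothetical helper: pair a tool list with a toolChoice setting."""
    if choice in ("auto", "any"):
        # These two modes take an empty object as their value
        tool_choice = {choice: {}}
    else:
        # Treat any other string as the name of the tool to force
        tool_choice = {"tool": {"name": choice}}
    return {"tools": tools, "toolChoice": tool_choice}


# Assumed schema for the lesson's datetime tool
datetime_tool = {
    "toolSpec": {
        "name": "get_current_datetime",
        "description": "Returns the current date and time in the given format.",
        "inputSchema": {
            "json": {
                "type": "object",
                "properties": {"date_format": {"type": "string"}},
            }
        },
    }
}

config = build_tool_config([datetime_tool], choice="get_current_datetime")
print(config["toolChoice"])  # {'tool': {'name': 'get_current_datetime'}}
```

The resulting dictionary would be passed to client.converse as the toolConfig argument.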

Multi-Part Message Structure

When Claude wants to use a tool, it returns an assistant message with multiple content parts instead of just text:

[Figure: Assistant message content list with a "Text" part and a "toolUse" part calling get_current_datetime with date_format %H:%M:%S.]

In this example, the response contains two parts:

  • Text Part - A human-readable explanation, such as "I can help you find out the current time. Let me find that information for you."
  • ToolUse Part - Structured data telling you which tool to run and which arguments to pass
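
Written out as a Python dictionary, such a message looks roughly like the sketch below. The toolUseId value is a made-up placeholder, and the sketch assumes each part is a dictionary with a single key that names its type.

```python
assistant_message = {
    "role": "assistant",
    "content": [
        {"text": "I can help you find out the current time. Let me find that information for you"},
        {
            "toolUse": {
                "toolUseId": "tooluse_example",  # hypothetical placeholder ID
                "name": "get_current_datetime",
                "input": {"date_format": "%H:%M:%S"},
            }
        },
    ],
}

# Assumes one key per part, so the first key identifies the part's type
part_types = [next(iter(part)) for part in assistant_message["content"]]
print(part_types)  # ['text', 'toolUse']
```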

Understanding the ToolUse Part

The ToolUse part contains three key pieces of information:

[Figure: Example ToolUse part naming the tool "get_current_datetime" with input date_format "%H:%M:%S", plus a toolUseId.]

  • toolUseId - A unique identifier you'll need when sending back the tool result
  • name - The exact tool name from your JSON schema that Claude wants to call
  • input - A dictionary of arguments Claude wants to pass to your tool function
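
One way to use all three fields is to look up a function by name, pass input as keyword arguments, and keep toolUseId alongside the output. In this sketch, the TOOL_FUNCTIONS registry, the run_tool helper, and the ID value are all assumptions.

```python
from datetime import datetime


def get_current_datetime(date_format="%Y-%m-%d %H:%M:%S"):
    return datetime.now().strftime(date_format)


# Hypothetical registry mapping schema names to Python functions
TOOL_FUNCTIONS = {"get_current_datetime": get_current_datetime}


def run_tool(tool_use):
    """Hypothetical helper: run the requested tool and return (id, output)."""
    func = TOOL_FUNCTIONS[tool_use["name"]]
    # Unpack the input dictionary into keyword arguments
    output = func(**tool_use["input"])
    return tool_use["toolUseId"], output


tool_use_id, output = run_tool({
    "toolUseId": "tooluse_example",  # hypothetical placeholder ID
    "name": "get_current_datetime",
    "input": {"date_format": "%H:%M:%S"},
})
print(tool_use_id, output)
```

Unpacking with ** works only when the property names in your schema match the parameter names of your function.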

Conversation Flow with Tools

Claude does not remember earlier requests, so tool use follows a conversation pattern in which you resend the complete message history each time:

[Figure: Our server sends Claude the whole history: the user message "What time is it?", the assistant's text and ToolUse parts, and a user message with the ToolResult part.]

When you receive a tool use request, you need to:

  1. Extract the tool name, input, and toolUseId from the ToolUse part
  2. Run your tool function with those arguments
  3. Wrap the output in a ToolResult part, tagged with the same toolUseId, inside a user message
  4. Send that message along with the complete conversation history, including the original user message and the assistant's tool use message
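
The steps above can be sketched as a single function that builds the messages for the next request. It assumes the Bedrock Converse toolResult shape (a toolUseId plus a content list). The build_followup helper, the ID value, and the fixed-output tool are hypothetical stand-ins.

```python
def build_followup(messages, assistant_parts, tool_functions):
    """Hypothetical helper: return the history to send in the next request."""
    results = []
    for part in assistant_parts:
        if "toolUse" not in part:
            continue  # text parts need no action
        tool_use = part["toolUse"]
        output = tool_functions[tool_use["name"]](**tool_use["input"])
        results.append({
            "toolResult": {
                "toolUseId": tool_use["toolUseId"],  # must match the request
                "content": [{"text": str(output)}],
            }
        })

    # Prior history, then the assistant's request, then the results as a user message
    return messages + [
        {"role": "assistant", "content": assistant_parts},
        {"role": "user", "content": results},
    ]


history = [{"role": "user", "content": [{"text": "What time is it?"}]}]
parts = [
    {"text": "Let me find that information for you"},
    {"toolUse": {
        "toolUseId": "tooluse_example",  # hypothetical placeholder ID
        "name": "get_current_datetime",
        "input": {"date_format": "%H:%M:%S"},
    }},
]
# Stand-in tool that always returns the same time
tools = {"get_current_datetime": lambda date_format: "12:00:00"}

next_messages = build_followup(history, parts, tools)
print([m["role"] for m in next_messages])  # ['user', 'assistant', 'user']
```

Looping over every part means that if Claude requests several tools at once, all of the results go back together in one user message.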

Updating Helper Functions

To handle multi-part messages, update your message helper functions so they accept either a plain string or a list of content parts:

python
def add_user_message(messages, content):
    if isinstance(content, str):
        # Wrap a plain string in a single text part
        user_message = {"role": "user", "content": [{"text": content}]}
    else:
        # Already a list of parts (e.g. tool results), so use it as-is
        user_message = {"role": "user", "content": content}
    messages.append(user_message)

def add_assistant_message(messages, content):
    if isinstance(content, str):
        # Wrap a plain string in a single text part
        assistant_message = {"role": "assistant", "content": [{"text": content}]}
    else:
        # Already a list of parts (e.g. text plus toolUse), so use it as-is
        assistant_message = {"role": "assistant", "content": content}
    messages.append(assistant_message)
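
As a quick check, the sketch below passes a string to one helper and a parts list to the other. The helpers are repeated in condensed form so the example runs on its own, and the toolUse part is a hypothetical sample.

```python
def add_user_message(messages, content):
    parts = [{"text": content}] if isinstance(content, str) else content
    messages.append({"role": "user", "content": parts})


def add_assistant_message(messages, content):
    parts = [{"text": content}] if isinstance(content, str) else content
    messages.append({"role": "assistant", "content": parts})


messages = []

# A string is wrapped in a text part
add_user_message(messages, "What time is it?")

# A list of parts is stored unchanged (hypothetical sample part)
add_assistant_message(messages, [
    {"toolUse": {"toolUseId": "tooluse_example", "name": "get_current_datetime", "input": {}}}
])

print(messages[0])  # {'role': 'user', 'content': [{'text': 'What time is it?'}]}
```

Either way, content ends up as a list of parts, so later code can treat every message the same way.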

You'll also want to update your chat function to return both the text (for display) and the full parts list (for the conversation history):

python
def chat(messages, system=None, temperature=1.0, stop_sequences=[], tools=None):
    # ... existing setup code ...
    
    response = client.converse(**params)
    
    text = response["output"]["message"]["content"][0]["text"]
    parts = response["output"]["message"]["content"]
    
    return text, parts
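
Text extraction deserves some care, because a response may contain a toolUse part with no text part before it. This sketch compares indexing the first part with filtering for text parts; the extract_text helper and the hand-written response dictionary are hypothetical.

```python
def extract_text(parts):
    """Hypothetical helper: join all text parts, ignoring other part types."""
    return "\n".join(part["text"] for part in parts if "text" in part)


# Hand-written response that contains only a toolUse part (hypothetical)
response = {"output": {"message": {"role": "assistant", "content": [
    {"toolUse": {"toolUseId": "tooluse_example", "name": "get_current_datetime", "input": {}}}
]}}}
parts = response["output"]["message"]["content"]

try:
    first_text = parts[0]["text"]
except KeyError:
    first_text = None  # the first part has no "text" key

print(first_text)                 # None
print(repr(extract_text(parts)))  # ''
```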

Checking the Stop Reason

Claude's response also includes a top-level stopReason field. When it equals "tool_use", Claude wants to call a tool rather than give a final text response, which is your signal to extract the tool information and execute the requested function. The chat() helper above doesn't surface this field yet, so for now you can detect tool use by checking the returned parts list for an entry with a toolUse key. You'll extend chat() to return stopReason directly in a later lesson.
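
A minimal sketch of both checks follows, using a hand-written response in place of a real API call. The get_tool_uses helper and the sample values are hypothetical.

```python
def get_tool_uses(parts):
    """Hypothetical helper: return the payload of every toolUse part."""
    return [part["toolUse"] for part in parts if "toolUse" in part]


# Hand-written stand-in for a converse() response (hypothetical values)
response = {
    "stopReason": "tool_use",
    "output": {"message": {"role": "assistant", "content": [
        {"text": "Let me find that information for you"},
        {"toolUse": {
            "toolUseId": "tooluse_example",
            "name": "get_current_datetime",
            "input": {"date_format": "%H:%M:%S"},
        }},
    ]}},
}

# With the full response, check the top-level field
wants_tool = response["stopReason"] == "tool_use"

# With only the parts list, look for toolUse entries
tool_uses = get_tool_uses(response["output"]["message"]["content"])

print(wants_tool, [t["name"] for t in tool_uses])  # True ['get_current_datetime']
```

An empty list is falsy in Python, so the result of get_tool_uses can serve directly as the condition of an if statement.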

With these patterns in place, you're ready to handle Claude's tool use requests and keep the conversation history complete across multi-turn tool interactions.