Computer use in Claude works just like regular tool use, because it's built on the same foundation you already know. The key difference is what the tool does: instead of asking to call a weather API or a database function, Claude asks to control a computer interface.

Tool Use Refresher

Before diving into computer use, let's quickly review how standard tool use works. When you want Claude to use a tool, you send a request that includes both a user message and a tool schema. The schema describes the functionality you want to expose to Claude: the tool's name, what it does, and the inputs it accepts.

[Figure: Our server sends Claude the message "What's the weather in San Francisco?" along with the get_weather_schema tool schema.]
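
Here's a minimal sketch of what that request might look like. It assumes the Amazon Bedrock Converse message layout (toolSpec, inputSchema, toolConfig). The description strings are illustrative, and other required fields such as the model ID are left out.

```python
# Assumption: field names follow the Bedrock Converse API layout.
get_weather_schema = {
    "toolSpec": {
        "name": "get_weather",
        # Illustrative description; Claude reads this to decide when to call the tool.
        "description": "Get the current weather for a location.",
        "inputSchema": {
            # The accepted inputs are described with JSON Schema.
            "json": {
                "type": "object",
                "properties": {
                    "location": {"type": "string", "description": "City name"},
                },
                "required": ["location"],
            }
        },
    }
}

# The request pairs the user message with the list of available tools.
request = {
    "messages": [
        {
            "role": "user",
            "content": [{"text": "What's the weather in San Francisco?"}],
        }
    ],
    "toolConfig": {"tools": [get_weather_schema]},
}
```

Notice that the schema only describes the tool. The function that fetches the weather never leaves your server.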

Here's the typical flow:

  1. You send Claude a question along with available tool schemas
  2. Claude analyzes the request and decides it needs to use a tool
  3. Claude responds with a tool use request containing the tool name and required inputs
  4. Your server executes the tool function and captures the result
  5. You send the tool result back to Claude, which uses it to continue its response

[Figure: Our server sends get_weather_schema; Claude replies with a toolUse naming get_weather, and our function returns "Sunny".]

For example, if you ask about the weather in San Francisco, Claude might request a get_weather call with the location parameter. Your server fetches the weather data, and you return the result to Claude.

[Figure: Our server asks Claude a question with a list of tools, Claude decides to use a tool, and we run code and send the result back.]
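
The five steps can be sketched as a small loop. To keep it runnable offline, fake_claude is a hypothetical scripted stand-in for the real model call (a real call would also send the tool schemas), and run_conversation is a hypothetical helper. The toolUse and toolResult blocks assume the Bedrock Converse message layout.

```python
def get_weather(location):
    """Stub tool that always reports the same weather."""
    return "Sunny"


# Maps each tool name Claude can request to the function that runs it.
TOOLS = {"get_weather": get_weather}


def fake_claude(messages):
    """Hypothetical stand-in for the model: asks for a tool, then answers."""
    last_block = messages[-1]["content"][0]
    if "toolResult" in last_block:
        weather = last_block["toolResult"]["content"][0]["text"]
        answer = f"It is {weather.lower()} in San Francisco."
        return {"role": "assistant", "content": [{"text": answer}]}
    tool_use = {
        "toolUseId": "tool-1",
        "name": "get_weather",
        "input": {"location": "San Francisco"},
    }
    return {"role": "assistant", "content": [{"toolUse": tool_use}]}


def run_conversation(question, call_model):
    """Hypothetical helper: loop until the model stops requesting tools."""
    # Step 1: send the question.
    messages = [{"role": "user", "content": [{"text": question}]}]
    while True:
        # Steps 2 and 3: the model replies, possibly with tool use requests.
        reply = call_model(messages)
        messages.append(reply)
        tool_uses = [b["toolUse"] for b in reply["content"] if "toolUse" in b]
        if not tool_uses:
            return "".join(b.get("text", "") for b in reply["content"])

        # Step 4: run each requested tool on our server.
        results = []
        for tool_use in tool_uses:
            output = TOOLS[tool_use["name"]](**tool_use["input"])
            # Assumption: Converse-style toolResult, matched to its request by ID.
            results.append({
                "toolResult": {
                    "toolUseId": tool_use["toolUseId"],
                    "content": [{"text": output}],
                }
            })

        # Step 5: send the results back as the next user message.
        messages.append({"role": "user", "content": results})


print(run_conversation("What's the weather in San Francisco?", fake_claude))
# prints: It is sunny in San Francisco.
```

The sketch uses a loop rather than a single round trip because Claude may request another tool after seeing a result.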

Computer Use: Same Flow, Different Tool

Computer use follows the same pattern. The difference is in what the "tool" does: instead of fetching weather data, it simulates computer interactions like mouse clicks and keyboard input.

[Figure: Three messages between our server and Claude for a tool that operates a computer, run in a Docker container with Firefox.]
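
One way to see how little changes is to route both kinds of request through a single dispatcher. In this sketch, SimulatedComputer and handle_tool_use are hypothetical names, the computer is an in-memory fake, and the left_click and type action names are assumptions about the tool's inputs.

```python
class SimulatedComputer:
    """Hypothetical in-memory stand-in for a real desktop."""

    def __init__(self):
        self.cursor = (0, 0)
        self.typed = ""

    def __call__(self, action, coordinate=None, text=None):
        # Assumption: action names such as "left_click" and "type".
        if action == "left_click":
            self.cursor = tuple(coordinate)
            return f"Clicked at {self.cursor}"
        if action == "type":
            self.typed += text
            return f"Typed {len(text)} characters"
        raise ValueError(f"Unsupported action: {action}")


def handle_tool_use(tool_use, tools):
    """Hypothetical dispatcher: look up the tool by name and call it."""
    return tools[tool_use["name"]](**tool_use["input"])


computer = SimulatedComputer()
tools = {"get_weather": lambda location: "Sunny", "computer": computer}

# Both requests have the same shape and take the same code path.
weather_request = {"name": "get_weather", "input": {"location": "San Francisco"}}
click_request = {
    "name": "computer",
    "input": {"action": "left_click", "coordinate": [120, 45]},
}

print(handle_tool_use(weather_request, tools))  # prints: Sunny
print(handle_tool_use(click_request, tools))    # prints: Clicked at (120, 45)
```

The dispatcher never needs to know which kind of tool it is calling. Only the function behind the name differs.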

When you enable computer use, you send Claude a special tool schema that is automatically expanded behind the scenes. The short schema on your end becomes a full interface telling Claude it can perform actions like:

  • Mouse movements and clicks
  • Keyboard input and key combinations
  • Taking screenshots
  • Scrolling and other interface interactions

[Figure: Our small computer_20250124 schema expands into a long one with action, coordinate, duration, and text properties.]

The schema you send specifies little more than the tool version and display size, so you don't have to describe each interaction yourself. The expanded specification covers all the computer interaction capabilities Claude needs.

[Figure: Minimal computer tool schema with display size, expanded into "action", "coordinate", "duration", and "text" properties.]
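
As a rough sketch, here is a minimal schema next to the kinds of inputs Claude might send back once it has been expanded. The computer_20250124 type and the action, coordinate, duration, and text properties come from the figures. The display field names, the 1024x768 size, and the individual action names are assumptions to check against the current documentation.

```python
# What you send: a tool version, a name, and the display size.
# Assumption: the display field names and the 1024x768 resolution.
computer_tool = {
    "type": "computer_20250124",
    "name": "computer",
    "display_width_px": 1024,
    "display_height_px": 768,
}

# What Claude might send back, using the expanded properties.
# Assumption: the specific action names listed here.
example_inputs = [
    {"action": "screenshot"},
    {"action": "left_click", "coordinate": [512, 60]},
    {"action": "type", "text": "San Francisco weather"},
    {"action": "key", "text": "Return"},
    {"action": "wait", "duration": 2},
]


def on_screen(tool_input, tool):
    """Hypothetical check that any coordinate falls inside the declared display."""
    if "coordinate" not in tool_input:
        return True
    x, y = tool_input["coordinate"]
    return 0 <= x < tool["display_width_px"] and 0 <= y < tool["display_height_px"]


print(all(on_screen(i, computer_tool) for i in example_inputs))  # prints: True
```

The display size matters because it tells Claude the range of coordinates it can work with.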

The Technical Implementation

To make computer use work, you need a computing environment that can programmatically execute the actions Claude requests. The reference implementation uses a Docker container running Firefox, along with code that can simulate keypresses and mouse movements.

When Claude decides to interact with the computer, it sends a tool use request, just as it would for any other tool. Your server receives the request and executes the corresponding action in the containerized environment, whether that's clicking a button, typing text, or taking a screenshot.
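
A minimal sketch of that translation step might look like this, assuming a Linux container with xdotool available for input and scrot for screenshots. The build_command and execute helpers, the action names, and the screenshot path are all illustrative, not the reference implementation's code.

```python
import subprocess

# Hypothetical location for screenshots inside the container.
SCREENSHOT_PATH = "/tmp/screen.png"


def build_command(tool_input):
    """Hypothetical helper: turn a computer tool input into an argument list."""
    action = tool_input["action"]
    # Assumption: xdotool handles input and scrot takes screenshots.
    if action == "mouse_move":
        x, y = tool_input["coordinate"]
        return ["xdotool", "mousemove", str(x), str(y)]
    if action == "left_click":
        if "coordinate" not in tool_input:
            # No coordinate given: click at the current pointer position.
            return ["xdotool", "click", "1"]
        x, y = tool_input["coordinate"]
        # Chain a move and a click of button 1 (the left button).
        return ["xdotool", "mousemove", str(x), str(y), "click", "1"]
    if action == "type":
        # "--" keeps text that starts with a dash from being read as an option.
        return ["xdotool", "type", "--", tool_input["text"]]
    if action == "key":
        return ["xdotool", "key", "--", tool_input["text"]]
    if action == "screenshot":
        return ["scrot", SCREENSHOT_PATH]
    raise ValueError(f"Unsupported action: {action}")


def execute(tool_input):
    """Run the command; raises CalledProcessError on a nonzero exit code."""
    subprocess.run(build_command(tool_input), check=True)


print(build_command({"action": "left_click", "coordinate": [120, 45]}))
# prints: ['xdotool', 'mousemove', '120', '45', 'click', '1']
```

Passing an argument list instead of a shell string means the text Claude asks to type is never interpreted by a shell.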

The key point is that Claude isn't directly controlling a computer. It makes tool requests, and your infrastructure translates those requests into actual computer interactions.

Getting Started

You don't need to build this infrastructure from scratch. Anthropic provides a reference implementation that includes the container, the browser, and the code that executes Claude's actions.

[Figure: Setup steps. Install any Docker runtime, such as orbstack.dev, get your AWS profile name from the credentials file, then start the container with docker run.]

To set up computer use, you need:

  1. A Docker runtime installed on your system
  2. An AWS profile configured locally (usually "default")
  3. The reference implementation from the Anthropic quickstarts repository
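
If you want to confirm the first two items before continuing, a quick check might look like this sketch. It assumes the docker command is on your PATH and that your credentials are in the usual ~/.aws/credentials location. Both function names are hypothetical.

```python
import configparser
import shutil
from pathlib import Path


def docker_available():
    """Hypothetical check: True if a docker executable is on the PATH."""
    return shutil.which("docker") is not None


def list_aws_profiles(credentials_path=None):
    """Hypothetical helper: return the profile names in the credentials file."""
    if credentials_path is None:
        # Assumption: credentials are in the default location.
        credentials_path = Path.home() / ".aws" / "credentials"
    # Each [section] in the INI-style file is a profile name.
    parser = configparser.ConfigParser(interpolation=None)
    parser.read(credentials_path)  # A missing file is silently skipped.
    return parser.sections()


if __name__ == "__main__":
    print("Docker found:", docker_available())
    print("AWS profiles:", list_aws_profiles())
```

The script prints only profile names, so your access keys stay out of the terminal output.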

Once you have these prerequisites, you can start the Docker container with a single command. This gives you the same interface shown in the demonstrations: a chat panel on the left where you talk to Claude, and a browser environment on the right where Claude interacts with web pages and applications.

[Figure: Claude Computer Use Demo, showing Firefox beside a chat panel that warns never to give access to sensitive accounts or data.]

The full setup guide is available in the Anthropic quickstarts repository on GitHub. The reference implementation provides everything you need to start experimenting with Claude's computer use capabilities in a safe, contained environment.