Claude's vision capabilities let you include images in your messages and ask Claude to analyze them, compare them, count objects in them, or perform many other visual tasks. This supports applications ranging from document analysis to automated assessments.

Image Handling Basics

When working with images in Claude, you need to understand a few key limitations:

  • Up to 20 images across all messages in a single request
  • Max size of 3.75 MB per image
  • Max height or width of 8000 px per image
  • Each image counts as a certain number of tokens: tokens = ⌈width / 28⌉ × ⌈height / 28⌉
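
The limits above can be checked before you send a request. Here is a minimal sketch, assuming you already know each image's width, height, and size in bytes. The function names are hypothetical, reading 3.75 MB as 3,750,000 bytes is an assumption (the stricter of the two common readings), and the token count is only an estimate because it ignores any resizing the service may apply.

```python
import math

MAX_IMAGES = 20        # across all messages in a single request
MAX_BYTES = 3_750_000  # assumption: 3.75 MB read as decimal megabytes
MAX_SIDE_PX = 8000     # applies to both height and width


def estimate_image_tokens(width: int, height: int) -> int:
    """Hypothetical helper: apply tokens = ceil(width / 28) * ceil(height / 28)."""
    return math.ceil(width / 28) * math.ceil(height / 28)


def check_images(images: list[tuple[int, int, int]]) -> int:
    """Hypothetical helper: validate (width, height, size_in_bytes) tuples.

    Returns the estimated token total, or raises ValueError on a violated limit.
    """
    if len(images) > MAX_IMAGES:
        raise ValueError(f"{len(images)} images exceeds the limit of {MAX_IMAGES}")
    for width, height, size in images:
        if size > MAX_BYTES:
            raise ValueError(f"{size} bytes exceeds the limit of {MAX_BYTES}")
        if max(width, height) > MAX_SIDE_PX:
            raise ValueError(f"{width}x{height} exceeds {MAX_SIDE_PX} px on a side")
    return sum(estimate_image_tokens(w, h) for w, h, _ in images)


print(estimate_image_tokens(1000, 1000))  # 36 * 36 = 1296
print(estimate_image_tokens(800, 600))    # 29 * 22 = 638
```

Because both dimensions are multiplied, halving an image's width and height cuts its estimated token cost to roughly a quarter.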

A slide with the image limits listed above and an older token formula, beside the Python code shown below that sends image.png bytes.

An image is another type of message part. For each image you want to send, include one image part in your user message. The structure looks like this:

python
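# Read the file in binary mode to get the raw image bytes.
with open("image.png", "rb") as f:
    image_bytes = f.read()

messages = []

add_user_message(messages, [
    # Image part: the file format plus the raw bytes.
    {
        "image": {
            "format": "png",
            "source": {"bytes": image_bytes}
        }
    },
    # Text part: the question about the image.
    {"text": "What do you see in this image?"}
])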

Multiple Images

You can send multiple images in a single message by adding multiple image parts. Claude can then analyze relationships between images, compare them, or answer questions that require understanding multiple visual inputs.

User message of two image parts plus the text "Is there a common theme between both images?", then Claude's text reply.
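
A message like that one can be sketched as follows. The helper names image_part and build_multi_image_message are hypothetical, the role/content wrapper is an assumption about how messages are stored, and the byte strings are placeholders for real file contents.

```python
def image_part(image_bytes: bytes, fmt: str = "png") -> dict:
    """Hypothetical helper: wrap raw bytes in an image part."""
    return {"image": {"format": fmt, "source": {"bytes": image_bytes}}}


def build_multi_image_message(images: list[bytes], question: str) -> dict:
    """Hypothetical helper: one image part per image, then the question."""
    parts = [image_part(data) for data in images]
    parts.append({"text": question})
    # Assumption: a message is a dict with "role" and "content" keys.
    return {"role": "user", "content": parts}


# Placeholder bytes; in practice, read these from files opened with "rb".
first_image = b"first image bytes"
second_image = b"second image bytes"

message = build_multi_image_message(
    [first_image, second_image],
    "Is there a common theme between both images?",
)
print(len(message["content"]))  # 3: two image parts and one text part
```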

Prompting Techniques

The most important thing to understand about Claude's vision capabilities is that the prompt engineering techniques you use for text also apply to images. You can significantly increase Claude's vision accuracy by providing guidelines, listing analysis steps, or including one-shot or multi-shot examples.

Claude answers "I count 13 marbles in this image" for a photo labeled "Image has 12 marbles", marked wrong with a red X.

For example, instead of simply asking "How many marbles are in this image?", you can provide a structured approach:

Analyze this image of marbles and determine the exact count using this methodology:
1. Begin by identifying each unique marble one at a time. Assign each a number as you identify it.
2. Verify your result by counting with a different method. Start from the bottom-left corner and work row by row, from left to right.
What is the exact, verified number of marbles in this image?

A marble photo and the step-by-step counting prompt go to Claude, whose reply "I count 12 marbles in this image" is correct.
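
In code, the structured prompt goes into the text part that follows the image. This is a minimal sketch that reuses the counting prompt above; the name build_counting_message, the role/content wrapper, and the placeholder bytes are assumptions.

```python
COUNTING_PROMPT = (
    "Analyze this image of marbles and determine the exact count "
    "using this methodology:\n"
    "1. Begin by identifying each unique marble one at a time. "
    "Assign each a number as you identify it.\n"
    "2. Verify your result by counting with a different method. "
    "Start from the bottom-left corner and work row by row, from left to right.\n"
    "What is the exact, verified number of marbles in this image?"
)


def build_counting_message(image_bytes: bytes) -> dict:
    """Hypothetical helper: pair one image with the step-by-step prompt."""
    # Assumption: a message is a dict with "role" and "content" keys.
    return {
        "role": "user",
        "content": [
            {"image": {"format": "png", "source": {"bytes": image_bytes}}},
            {"text": COUNTING_PROMPT},
        ],
    }


# Placeholder bytes stand in for the marble photo.
messages = [build_counting_message(b"marble photo bytes")]
```

The second step asks for a recount in a different order, which gives Claude a chance to catch a marble it skipped or counted twice in the first pass.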

Another effective technique is one-shot prompting, where you provide an example image with the correct analysis before asking Claude to analyze your target image:

An example photo labeled as 11 marbles, then a target photo; Claude correctly replies "I count 12 marbles in this image".
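
One way to lay out that one-shot request is to interleave image and text parts in a single user message: the example image, its known answer, the target image, and then the question. In this sketch, the name build_one_shot_message, the wording of both text parts, the role/content wrapper, and the placeholder bytes are all assumptions.

```python
def build_one_shot_message(
    example_bytes: bytes, example_count: int, target_bytes: bytes
) -> dict:
    """Hypothetical helper: one solved example followed by the target image."""
    # Assumption: a message is a dict with "role" and "content" keys.
    return {
        "role": "user",
        "content": [
            # The example image, followed by its correct answer.
            {"image": {"format": "png", "source": {"bytes": example_bytes}}},
            {"text": f"The image above contains {example_count} marbles."},
            # The target image, followed by the question to answer.
            {"image": {"format": "png", "source": {"bytes": target_bytes}}},
            {"text": "How many marbles are in this second image?"},
        ],
    }


# Placeholder bytes stand in for the two photos.
message = build_one_shot_message(b"example photo bytes", 11, b"target photo bytes")
print(message["content"][1]["text"])  # The image above contains 11 marbles.
```

Placing each text part directly after its image makes it clear which description belongs to which photo. For multi-shot prompting, repeat the example pair for each additional solved image.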

Real-World Example: Fire Risk Assessments

A practical application of Claude's vision capabilities is automated fire risk assessment for insurance companies. Instead of sending an inspector to each property, a company can give Claude high-resolution satellite imagery and ask it to evaluate the risk.

Annotated satellite photo of a house surrounded by dense trees, with arrows marking three of the risk factors listed below.

The system can analyze several key factors:

  • Dense, close-packed trees near the residence
  • Difficult access routes for emergency vehicles
  • Branches overhanging the residence
  • Overall tree density and spacing

Here's how you might structure such an analysis:

python
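# Load the satellite image of the property as raw bytes.
with open("./images/prop7.png", "rb") as f:
    image_bytes = f.read()

messages = []

# Assumption: add_user_message and chat are helpers you have already defined,
# and prompt is a string holding the fire risk analysis instructions.
add_user_message(messages, [
    {"image": {"format": "png", "source": {"bytes": image_bytes}}},
    {"text": prompt}
])

# Send the conversation to Claude and keep its assessment.
response = chat(messages)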
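
The snippet above calls chat without defining it. The image part layout matches the Amazon Bedrock Converse API, so here is one possible definition, assuming that API is the one in use. The factory name make_chat is hypothetical, and the client and model ID are left for you to supply.

```python
def make_chat(client, model_id: str):
    """Hypothetical factory: bind a client and model ID into a chat function.

    Assumption: client is a boto3 "bedrock-runtime" client, which provides
    the converse method.
    """

    def chat(messages: list[dict]) -> str:
        response = client.converse(modelId=model_id, messages=messages)
        parts = response["output"]["message"]["content"]
        # Join the text parts of the reply and skip any other part types.
        return "".join(part["text"] for part in parts if "text" in part)

    return chat
```

With boto3 installed and AWS credentials and a region configured, you could create the helper with chat = make_chat(boto3.client("bedrock-runtime"), model_id). Passing the client in also lets you substitute a stub during testing.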

For complex visual analysis like this, the key is a detailed, structured prompt that guides Claude through specific analysis steps rather than asking for a single overall assessment.
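
As a sketch of such a prompt, the four risk factors listed earlier can each become a numbered analysis step. The name build_fire_risk_prompt, the step wording, and the low/medium/high rating scale are assumptions for illustration, not an insurance standard.

```python
RISK_FACTORS = [
    "dense, close-packed trees near the residence",
    "difficult access routes for emergency vehicles",
    "branches overhanging the residence",
    "overall tree density and spacing",
]


def build_fire_risk_prompt(factors: list[str]) -> str:
    """Hypothetical helper: turn risk factors into numbered analysis steps."""
    # Anchor the analysis on the building before looking at its surroundings.
    steps = ["Locate the residence and describe its position in the image."]
    steps += [
        f"Assess this factor and describe the visible evidence: {factor}."
        for factor in factors
    ]
    # Assumption: a three-level rating scale, chosen only for this example.
    steps.append(
        "Rate the overall fire risk as low, medium, or high, "
        "and justify the rating using your findings."
    )
    numbered = "\n".join(f"{i}. {step}" for i, step in enumerate(steps, start=1))
    return f"Analyze this satellite image using the following steps:\n{numbered}"


prompt = build_fire_risk_prompt(RISK_FACTORS)
print(prompt)
```

Asking for the rating last means Claude records its observations first, so a reviewer can check the rating against the evidence it cited.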

Remember: when working with images, don't settle for a bare one-line question. Apply the same prompt engineering techniques you've learned for text to improve the accuracy of Claude's visual analysis.