Now that our MCP server is working, it's time to build the client side. The client lets our application communicate with the MCP server and use the tools it exposes.

Understanding the Client Architecture

Before diving into the code, let's clarify an important point about MCP projects. Normally, you'd implement either an MCP client or an MCP server, not both. We're building both in this project only so you can see how they work together.

Diagram of our server containing the MCP client, which connects both ways to a separate MCP server.

The MCP client consists of two main components working together:

Diagram of mcp_client.py containing the MCP Client and the Client Session, which connects to a separate MCP server.

  • MCP Client - A custom class we create to make using the session easier
  • Client Session - The actual connection to the server (part of the MCP Python SDK)

The client session handles the low-level communication, but its resources must be cleaned up carefully when your program shuts down. That's why we wrap it in our own class, which manages that cleanup automatically.
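
To see what that wrapping can look like, here's a minimal sketch using an async context manager and Python's AsyncExitStack. The names ClientWrapper and open_session are hypothetical, and open_session is only a stand-in for the SDK calls that open a real session, so the project's class may be organized differently.

```python
import asyncio
from contextlib import AsyncExitStack, asynccontextmanager

events: list[str] = []


@asynccontextmanager
async def open_session():
    # Hypothetical stand-in for the SDK calls that open a client session.
    events.append("session opened")
    try:
        yield object()
    finally:
        events.append("session closed")


class ClientWrapper:
    """Hypothetical wrapper that owns the session and its cleanup."""

    def __init__(self):
        self._stack = AsyncExitStack()
        self._session = None

    def session(self):
        # Fail clearly if someone uses the client before it has connected.
        if self._session is None:
            raise ConnectionError("Not connected; use 'async with' first.")
        return self._session

    async def __aenter__(self):
        # The stack remembers how to close everything entered through it.
        self._session = await self._stack.enter_async_context(open_session())
        return self

    async def __aexit__(self, exc_type, exc, tb):
        # Runs on normal exit and on errors, so the session is always closed.
        await self._stack.aclose()
        self._session = None


async def main():
    try:
        async with ClientWrapper() as client:
            client.session()
            raise RuntimeError("simulated crash")
    except RuntimeError:
        events.append("error handled")


asyncio.run(main())
print(events)  # ['session opened', 'session closed', 'error handled']
```

Notice that the session closes even though the code inside the block raised an error. An exit stack also helps when there is more than one resource to release, since it closes them in reverse order.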

How the Client Fits Into Our Application

Remember our application flow diagram? The client steps in at two key moments:

Sequence diagram of the application flow, highlighting where our CLI code uses the client to list tools and to call a tool.

Our CLI code uses the client to:

  • Get a list of available tools to send to Claude
  • Execute tools when Claude requests them

Implementing Core Client Functions

Let's implement the two essential functions: list_tools and call_tool.

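For list_tools, we get the active session and ask it for the available tools:

```python
# Method of our MCP Client class; requires: from mcp import types
async def list_tools(self) -> list[types.Tool]:
    result = await self.session().list_tools()
    return result.tools  # unwrap the list of tools from the response
```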

For call_tool, we pass the tool name and input parameters to the server:

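```python
# Method of our MCP Client class; requires: from mcp import types
async def call_tool(
    self, tool_name: str, tool_input: dict
) -> types.CallToolResult | None:
    # Forward the request to the server and return its result unchanged
    return await self.session().call_tool(tool_name, tool_input)
```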

That's it! The session handles the protocol details for us: it sends each request to the server and parses the response.
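
Since call_tool hands back a result object rather than a plain string, the calling code still has to unpack it. Here's a rough sketch of how that might look, assuming the result carries a content list and an isError flag as in the MCP spec. FakeSession, TextBlock, ToolResult, result_text, and the doc_id parameter are all hypothetical.

```python
import asyncio
from dataclasses import dataclass


@dataclass
class TextBlock:
    # Hypothetical stand-in for a text content block.
    text: str
    type: str = "text"


@dataclass
class ToolResult:
    # Hypothetical stand-in for CallToolResult (field names assumed from the MCP spec).
    content: list
    isError: bool = False


class FakeSession:
    # Hypothetical session that answers locally instead of contacting a server.
    async def call_tool(self, name: str, arguments: dict) -> ToolResult:
        if name != "read_doc_contents":
            return ToolResult([TextBlock(f"Unknown tool: {name}")], isError=True)
        # doc_id is an assumed parameter name.
        return ToolResult([TextBlock(f"Contents of {arguments['doc_id']}")])


def result_text(result) -> tuple[str, bool]:
    """Hypothetical helper: return (joined text, whether the call failed)."""
    if result is None:
        return "", True
    text = "\n".join(b.text for b in result.content if b.type == "text")
    return text, result.isError


session = FakeSession()
ok = asyncio.run(session.call_tool("read_doc_contents", {"doc_id": "report.pdf"}))
bad = asyncio.run(session.call_tool("missing_tool", {}))
print(result_text(ok))   # ('Contents of report.pdf', False)
print(result_text(bad))  # ('Unknown tool: missing_tool', True)
```

Keeping the error flag next to the text lets you pass a failure back to Claude instead of treating it as a normal answer.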

Testing the Client

The client file includes a simple test harness at the bottom. You can run it directly to verify everything works:

```bash
uv run mcp_client.py
```

This will connect to your MCP server and print out the available tools. You should see output showing your tool definitions, including names, descriptions, and input schemas.
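
If you're curious what a harness like this does, the sketch below shows one possible shape. It is not the project's exact code: FakeClient and describe are hypothetical, the sample schema is simplified, and the inputSchema field name comes from the MCP spec.

```python
import asyncio
import json
from types import SimpleNamespace


class FakeClient:
    # Hypothetical stand-in for our client; it returns one of the server's tools.
    async def __aenter__(self):
        return self

    async def __aexit__(self, exc_type, exc, tb):
        return None

    async def list_tools(self):
        schema = {"type": "object", "properties": {"doc_id": {"type": "string"}}}
        return [
            SimpleNamespace(
                name="read_doc_contents",
                description="Read the contents of a document and return it as a string.",
                inputSchema=schema,  # simplified schema
            )
        ]


def describe(tool) -> str:
    # Hypothetical helper: one line with the name, description, and input schema.
    return f"{tool.name}: {tool.description} {json.dumps(tool.inputSchema)}"


async def main() -> list[str]:
    # Connect, list the tools, print them, then disconnect on exit.
    async with FakeClient() as client:
        lines = [describe(tool) for tool in await client.list_tools()]
    print("\n".join(lines))
    return lines


if __name__ == "__main__":
    asyncio.run(main())
```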

Important Schema Differences

Here's a gotcha you need to know about: MCP tool definitions can't be sent to Claude as-is. The MCP spec has its own format for tool schemas, and it differs slightly from the format Bedrock requires.

Don't worry, the project already includes code that handles this conversion. The to_bedrock_tools function in core/bedrock.py translates MCP tool definitions into the format Bedrock expects when we call Claude.
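
To give you a feel for the difference, here's a minimal sketch of such a conversion, assuming the project calls the Bedrock Converse API, which nests each tool under toolSpec and its schema under inputSchema.json. The function convert_tools is hypothetical; check to_bedrock_tools for the real logic.

```python
def convert_tools(mcp_tools: list[dict]) -> list[dict]:
    """Hypothetical converter from MCP-style tools to the Converse toolSpec shape."""
    converted = []
    for tool in mcp_tools:
        spec = {
            "name": tool["name"],
            # The JSON Schema itself is unchanged; it is only wrapped in "json".
            "inputSchema": {"json": tool["inputSchema"]},
        }
        # The description is optional in MCP, so copy it only when present.
        if tool.get("description"):
            spec["description"] = tool["description"]
        converted.append({"toolSpec": spec})
    return converted


# Sample definition of the server's read_doc_contents tool, with a simplified schema.
mcp_tool = {
    "name": "read_doc_contents",
    "description": "Read the contents of a document and return it as a string.",
    "inputSchema": {
        "type": "object",
        "properties": {"doc_id": {"type": "string"}},
        "required": ["doc_id"],
    },
}

bedrock_tools = convert_tools([mcp_tool])
print(bedrock_tools[0]["toolSpec"]["name"])  # read_doc_contents
```

Under this assumption, the information is the same on both sides and only the nesting changes.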

Testing with Claude

Now that both the server and client are working, you can test the complete flow. Try running your main application and asking Claude to read a document:

```bash
uv run main.py
```

Then ask: "What are the contents of the report.pdf document?"

Here's what happens next:

  1. Claude receives the list of available tools from your client
  2. Claude decides to use the read_doc_contents tool
  3. Your client executes that tool on the MCP server
  4. Claude receives the document contents and responds
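
The four steps above can be sketched as a small loop. This is a simplified illustration, assuming message shapes in the style of the Bedrock Converse API; FakeClient, fake_claude, answer, the doc_id parameter, and the tool-use ID are hypothetical stand-ins so the example runs without a server or AWS credentials.

```python
import asyncio


class FakeClient:
    # Hypothetical stand-in for our MCP client.
    async def list_tools(self):
        return [{"name": "read_doc_contents"}]

    async def call_tool(self, tool_name: str, tool_input: dict) -> str:
        return f"Text of {tool_input['doc_id']}"  # doc_id is an assumed name


def fake_claude(messages: list[dict], tools: list[dict]) -> dict:
    # Hypothetical model: request a tool first, then answer from its result.
    last = messages[-1]["content"][0]
    if "toolResult" in last:
        text = last["toolResult"]["content"][0]["text"]
        content, stop = [{"text": f"The document says: {text}"}], "end_turn"
    else:
        use = {
            "toolUseId": "tool-1",
            "name": tools[0]["name"],
            "input": {"doc_id": "report.pdf"},
        }
        content, stop = [{"toolUse": use}], "tool_use"
    message = {"role": "assistant", "content": content}
    return {"output": {"message": message}, "stopReason": stop}


async def answer(client, question: str) -> str:
    tools = await client.list_tools()  # step 1: gather tools to send along
    messages = [{"role": "user", "content": [{"text": question}]}]
    while True:
        response = fake_claude(messages, tools)
        message = response["output"]["message"]
        messages.append(message)
        if response["stopReason"] != "tool_use":
            return message["content"][0]["text"]  # step 4: final reply
        results = []
        for block in message["content"]:
            if "toolUse" not in block:
                continue
            use = block["toolUse"]  # step 2: the tool Claude chose
            text = await client.call_tool(use["name"], use["input"])  # step 3
            results.append(
                {"toolResult": {"toolUseId": use["toolUseId"], "content": [{"text": text}]}}
            )
        # Tool results go back to the model as a new user message.
        messages.append({"role": "user", "content": results})


reply = asyncio.run(answer(FakeClient(), "What are the contents of report.pdf?"))
print(reply)  # The document says: Text of report.pdf
```

Using a loop instead of a single round trip lets Claude request several tools in a row before it gives a final answer.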

The client acts as the bridge between your application code and the MCP server, making it easy to expose server functionality to Claude and other parts of your system.