Implementing the RAG flow

Lesson 37 · 15 min

This walkthrough implements the RAG (Retrieval-Augmented Generation) flow with a practical example. We'll build a simple vector database from scratch and run all five steps of the workflow against a sample report document.

Setting Up the Vector Database

The implementation uses a custom VectorIndex class that stores embeddings and runs similarity searches over them. We only need two of its methods: add_vector, which stores an embedding with its metadata, and search, which returns the stored entries closest to a query embedding.
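The class itself isn't listed here, so the following is a minimal sketch of what it could look like. The names VectorIndex, add_vector, and search, along with the (document, distance) result pairs, match how the class is used in this lesson. The internals (plain lists, a brute-force scan, the private helper, and the toy vectors) are assumptions for illustration.

```python
import math


class VectorIndex:
    """Hypothetical in-memory index; the lesson's actual class may differ."""

    def __init__(self):
        self._vectors = []    # embeddings, in insertion order
        self._documents = []  # metadata dicts, aligned with _vectors

    def add_vector(self, vector, document):
        # All stored vectors must share one dimensionality to be comparable.
        if self._vectors and len(vector) != len(self._vectors[0]):
            raise ValueError("vector dimensions do not match")
        self._vectors.append(list(vector))
        self._documents.append(document)

    def search(self, query, k):
        # Brute force: score every stored vector, then keep the k closest.
        scored = [
            (doc, self._cosine_distance(query, vec))
            for vec, doc in zip(self._vectors, self._documents)
        ]
        scored.sort(key=lambda pair: pair[1])
        return scored[:k]

    @staticmethod
    def _cosine_distance(a, b):
        dot = sum(x * y for x, y in zip(a, b))
        norms = math.sqrt(sum(x * x for x in a)) * math.sqrt(sum(y * y for y in b))
        if norms == 0:
            return 1.0  # assumption: treat a zero vector as unrelated
        return 1.0 - dot / norms


# Toy 2-D vectors, made up for illustration.
demo = VectorIndex()
demo.add_vector([1.0, 0.0], {"content": "finance"})
demo.add_vector([0.0, 1.0], {"content": "software"})
closest = demo.search([0.1, 0.9], 1)
print(closest[0][0]["content"])  # software
```

A linear scan compares the query against every stored vector, which is fine for a single report but grows with the number of chunks.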

The Five-Step RAG Implementation

Step 1: Chunk the Text by Section

First, we load the source document and split it with the same section-based chunking approach we used earlier:

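```python
# Read the whole report into a single string
with open("./report.md", "r", encoding="utf-8") as f:
    text = f.read()

# Split the report into one chunk per section
chunks = chunk_by_section(text)
```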

This breaks our report into logical sections that can be processed independently.
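If you don't have the earlier helper at hand, here is chunk_by_section. It splits the report on level-two Markdown headings ("## "); the sample text is ours.

```python
import re


def chunk_by_section(document_text):
    # Split on each "## " header marker; the heading text stays at the start of its chunk.
    pattern = r"\n## "
    return re.split(pattern, document_text)


# Made-up sample standing in for report.md.
sample = (
    "# Report\nIntro text.\n\n"
    "## Methodology\nHow we worked.\n\n"
    "## Software Engineering\nWhat we shipped.\n"
)
sections = chunk_by_section(sample)
print(len(sections))  # 3
```

Keeping the heading text inside its chunk means the section title contributes to that chunk's embedding.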

Step 2: Generate Embeddings for Each Chunk

Next, we create embeddings for every chunk using a list comprehension:

```python
# One embedding per chunk, in the same order as chunks
embeddings = [generate_embedding(chunk) for chunk in chunks]
```

Each chunk is converted into a numerical vector. The comprehension makes one API call per chunk, one after another, so this step takes some time to complete.
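To try the flow without calling an API, you can swap in a local stand-in with the same shape: text in, fixed-length list of floats out. The sketch below uses feature hashing (counting words in hashed buckets), which is not what a real embedding model does and captures word overlap rather than meaning. DIMENSIONS and the sample strings are hypothetical.

```python
import hashlib
import re

DIMENSIONS = 64  # hypothetical size; a real model fixes its own


def generate_embedding(text):
    """Offline stand-in only: hashed word counts, not a semantic embedding."""
    vector = [0.0] * DIMENSIONS
    for word in re.findall(r"[a-z0-9]+", text.lower()):
        # A stable hash sends the same word to the same bucket on every run.
        digest = hashlib.sha256(word.encode("utf-8")).digest()
        bucket = int.from_bytes(digest[:4], "big") % DIMENSIONS
        vector[bucket] += 1.0
    return vector


chunks = ["Software engineering update", "Methodology overview"]
embeddings = [generate_embedding(chunk) for chunk in chunks]
print([len(e) for e in embeddings])  # [64, 64]
```

Every chunk maps to a vector of the same length regardless of how long its text is, and that shared length is what makes the vectors comparable.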

Step 3: Store Embeddings in the Vector Database

Now we create our vector store and populate it with both embeddings and their associated text:

```python
store = VectorIndex()

# Pair each embedding with the text it was generated from
for embedding, chunk in zip(embeddings, chunks):
    store.add_vector(embedding, {"content": chunk})
```

Note that we store the original text as metadata next to each embedding. A search that returned only lists of numbers wouldn't be useful; the metadata lets us map every match back to the chunk it came from.
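The pairing relies on the two lists lining up, and zip stops silently at the shorter one. A small guard can catch a missing embedding before anything is stored. In this sketch, pair_embeddings, the extra "position" field, and the sample values are hypothetical additions.

```python
def pair_embeddings(embeddings, chunks):
    """Hypothetical helper: build (embedding, metadata) pairs for the index."""
    # zip() would silently drop the extras, so fail loudly on a mismatch.
    if len(embeddings) != len(chunks):
        raise ValueError("expected exactly one embedding per chunk")
    return [
        # "position" is an assumed extra field recording the chunk's order.
        (embedding, {"content": chunk, "position": i})
        for i, (embedding, chunk) in enumerate(zip(embeddings, chunks))
    ]


pairs = pair_embeddings([[0.1, 0.2], [0.3, 0.4]], ["first", "second"])
print(pairs[1][1])  # {'content': 'second', 'position': 1}
```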

Step 4: Generate User Query Embedding

When a user asks a question, we embed it with the same function we used for the chunks:

```python
# Embed the question with the same model used for the chunks
user_embedding = generate_embedding("What did the software engineering dept do last year?")
```

This creates a vector representation of the user's question that can be compared against our stored embeddings. The comparison is only meaningful when the question and the chunks are embedded by the same model.

Step 5: Search and Retrieve Relevant Chunks

Finally, we search our vector store to find the most similar content:

python
results = store.search(user_embedding, 2)

for doc, distance in results:
    print(distance, "\n", doc["content"][0:200], "\n")

This returns the two most relevant chunks along with their cosine distance scores. Lower distances indicate higher similarity.

Figure: the user query vector (0.1, 0.89) goes to the vector database, which returns the vector (0.295, 0.955) for the software engineering section.
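To see how such a match is scored, here is a worked sketch using the standard definition of cosine distance. The symbols q (query) and s (section) are our own labels, and we assume these two-dimensional vectors are simplified illustrations, so the result isn't expected to match the distances from the actual run.

$$
d(q, s) = 1 - \frac{q \cdot s}{\lVert q \rVert \, \lVert s \rVert}
$$

$$
\begin{aligned}
q \cdot s &= (0.1)(0.295) + (0.89)(0.955) = 0.87945 \\
\lVert q \rVert &= \sqrt{0.1^2 + 0.89^2} \approx 0.8956 \\
\lVert s \rVert &= \sqrt{0.295^2 + 0.955^2} \approx 0.9995 \\
d(q, s) &\approx 1 - \frac{0.87945}{0.8952} \approx 0.018
\end{aligned}
$$

Under this definition the distance is 0 for vectors pointing the same way, 1 for perpendicular vectors, and 2 for opposite ones.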

Understanding the Results

The search returns results sorted from smallest to largest distance. In our example, the software engineering section had the lowest distance (0.71), making it the top match. The methodology section came a close second at 0.72.

The distance metric helps you understand how confident the system is about the relevance of each result. Closer distances mean better matches to the user's query.
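One way to act on the distances is to discard matches beyond a cutoff. The sketch below reuses the two distances from our example; filter_by_distance, the placeholder content strings, and both cutoff values are hypothetical, and a real cutoff would need tuning for your embedding model and data.

```python
def filter_by_distance(results, max_distance):
    """Hypothetical helper: keep only matches within max_distance."""
    return [(doc, dist) for doc, dist in results if dist <= max_distance]


# Distances from the lesson's example; the content strings are placeholders.
results = [
    ({"content": "software engineering section"}, 0.71),
    ({"content": "methodology section"}, 0.72),
]

loose = filter_by_distance(results, 0.75)  # assumed cutoff: keeps both
strict = filter_by_distance(results, 0.5)  # assumed cutoff: keeps neither
print(len(loose), len(strict))  # 2 0
```

An empty list gives the application a chance to report that nothing relevant was found instead of passing weak matches to the model.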

Why Store Text with Embeddings

Storing the original text alongside each embedding is what connects retrieval to generation. A language model needs readable context in its prompt, not arrays of numbers. Because each result carries its source text, you can pass the retrieved chunks straight to the model as context.
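As a rough sketch of that handoff, the function below assembles a prompt from (document, distance) pairs like the ones search returns. The name build_prompt, the prompt wording, the context tags, and the sample text are assumptions, not a required format.

```python
def build_prompt(question, results):
    """Hypothetical helper: place retrieved chunk text ahead of the question."""
    # Only the stored text is used; the distances are ignored here.
    context = "\n\n".join(doc["content"] for doc, _distance in results)
    # The wording and <context> tags are an assumed template.
    return (
        "Answer the question using only the context provided.\n\n"
        f"<context>\n{context}\n</context>\n\n"
        f"Question: {question}"
    )


# Placeholder chunk text standing in for real search results.
retrieved = [
    ({"content": "Software engineering section text."}, 0.71),
    ({"content": "Methodology section text."}, 0.72),
]
prompt = build_prompt(
    "What did the software engineering dept do last year?", retrieved
)
print(prompt)
```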

These five steps make up the core of the RAG workflow. Further optimizations can improve performance in real-world scenarios.