Model Context Protocol (MCP) is a communication layer that provides Claude with context and tools without requiring you to write a bunch of tedious integration code. Instead of making you build every tool function yourself, MCP shifts that work to specialized servers that define and run the tools for you.

[Figure: Our server's MCP Client connects to two MCP Servers that each hold tools, prompts, and resources and call an outside service.]

When you first encounter MCP, you'll see diagrams showing the basic architecture: an MCP Client (running inside your server) connects to MCP Servers that contain tools, prompts, and resources. Each MCP Server acts as an interface to an outside service such as GitHub, AWS, or a database.
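To make that layout concrete, here is a minimal in-memory sketch of the relationships. It is not an MCP SDK: the Server and Client classes and the AWS, prompt, and resource entries are all hypothetical, and there is no networking. In a real application you would usually hold one client session per server; the sketch folds those sessions into a single object for brevity.

```python
from dataclasses import dataclass, field


@dataclass
class Server:
    """Hypothetical stand-in for one MCP Server fronting one outside service."""
    service: str
    tools: list[str] = field(default_factory=list)
    prompts: list[str] = field(default_factory=list)
    resources: list[str] = field(default_factory=list)


class Client:
    """Hypothetical stand-in for the client side that lives in your server."""

    def __init__(self, servers: list[Server]) -> None:
        self.servers = servers

    def all_tools(self) -> list[str]:
        # Merge every server's tool names into one list to offer to Claude.
        return [tool for server in self.servers for tool in server.tools]

    def server_for(self, tool: str) -> Server:
        # Return the first connected server that provides the requested tool.
        for server in self.servers:
            if tool in server.tools:
                return server
        raise KeyError(f"no connected server provides {tool!r}")


# Assumed example contents for two servers.
github = Server("GitHub", tools=["get_repos", "search_issues"], prompts=["review_pr"])
aws = Server("AWS", tools=["list_buckets"], resources=["billing_report"])
client = Client([github, aws])

print(client.all_tools())  # ['get_repos', 'search_issues', 'list_buckets']
print(client.server_for("list_buckets").service)  # AWS
```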

The Problem MCP Solves

Let's say you're building a chat interface where users can ask Claude about their GitHub data, with questions like "What open pull requests are there across all my repositories?" To handle this without MCP, you'd need to write a tool for every GitHub operation you want to support.

[Figure: Mockup of the sample chat app, with the user question quoted above, an AI reply showing three dots, and a Send button.]

GitHub covers a lot of ground: repositories, pull requests, issues, projects, and much more. Because each operation needs its own tool, building a complete GitHub integration means authoring a huge number of tool schemas and functions:

[Figure: Our server holding eight GitHub tools such as get_repos and search_issues, each with its own schema and function.]
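Here is a rough sketch of what just two of those tools might look like when written by hand. The tool names come from the figure; their parameters, descriptions, return values, and the fetch_json helper are assumptions for illustration. It uses GitHub's public REST endpoints and leaves out authentication, pagination, and error handling.

```python
import json
from urllib.parse import quote, urlencode
from urllib.request import Request, urlopen

API = "https://api.github.com"


def fetch_json(url: str):
    """Hypothetical helper: GET a URL and decode the JSON body."""
    request = Request(url, headers={"Accept": "application/vnd.github+json"})
    with urlopen(request, timeout=10) as response:
        return json.load(response)


# Tool 1, part 1: the schema Claude reads (parameter name is an assumption).
GET_REPOS_SCHEMA = {
    "name": "get_repos",
    "description": "List a GitHub user's public repositories.",
    "input_schema": {
        "type": "object",
        "properties": {"username": {"type": "string"}},
        "required": ["username"],
    },
}


# Tool 1, part 2: the function your server runs.
def get_repos(username: str, fetch=fetch_json) -> list[str]:
    repos = fetch(f"{API}/users/{quote(username, safe='')}/repos")
    return [repo["full_name"] for repo in repos]


# Tool 2, part 1: another schema (parameter name is an assumption).
SEARCH_ISSUES_SCHEMA = {
    "name": "search_issues",
    "description": "Search GitHub issues and pull requests.",
    "input_schema": {
        "type": "object",
        "properties": {"query": {"type": "string"}},
        "required": ["query"],
    },
}


# Tool 2, part 2: another function.
def search_issues(query: str, fetch=fetch_json) -> list[str]:
    params = urlencode({"q": query})
    results = fetch(f"{API}/search/issues?{params}")
    return [item["title"] for item in results["items"]]


# Registry mapping each tool name to its schema and function.
TOOLS = {
    "get_repos": (GET_REPOS_SCHEMA, get_repos),
    "search_issues": (SEARCH_ISSUES_SCHEMA, search_issues),
}
```

The fetch parameter is there so the functions can be tested without network access. Every additional GitHub operation repeats the same schema-plus-function pattern.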

This creates a lot of code that you have to write, test, and maintain. That's where MCP comes in.

How MCP Works

MCP shifts the burden of tool definitions and execution from your server to dedicated MCP Servers. Instead of writing all those GitHub tools yourself, you connect to a GitHub MCP Server that already has them implemented.

[Figure: Our server holds the get_repos tool with its "schema" and "fn", and exchanges messages with an empty MCP Server and Claude.]

The MCP Server acts as a wrapper around the outside service, providing pre-built tools that Claude can use. You get access to every GitHub operation the server implements without writing any of the GitHub-specific integration code yourself.

[Figure: Our server talks both ways with Claude and with a GitHub MCP Server whose get_repos tool, a schema and a function, calls GitHub.]
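As a simplified sketch of the wrapper idea, the code below plays the role of the GitHub MCP Server: it owns both the schema and the function for get_repos and answers tools/list and tools/call requests. The handle function, the username parameter, and the stubbed GitHub call are hypothetical. A real server would also handle initialization, a transport, and tool failures, typically through an MCP SDK.

```python
import json


def get_repos(username: str) -> list[str]:
    # Hypothetical stub: a real server would call GitHub's API here.
    return [f"{username}/example-repo"]


# The schema and the function both live on the MCP Server.
TOOLS = {
    "get_repos": {
        "schema": {
            "name": "get_repos",
            "description": "List a GitHub user's repositories.",
            "inputSchema": {
                "type": "object",
                "properties": {"username": {"type": "string"}},  # assumed parameter
                "required": ["username"],
            },
        },
        "fn": get_repos,
    }
}


def handle(raw: str) -> str:
    """Hypothetical dispatcher: answer one JSON-RPC request with one reply."""
    request = json.loads(raw)
    reply = {"jsonrpc": "2.0", "id": request["id"]}
    if request["method"] == "tools/list":
        reply["result"] = {"tools": [tool["schema"] for tool in TOOLS.values()]}
    elif request["method"] == "tools/call":
        params = request["params"]
        tool = TOOLS.get(params["name"])
        if tool is None:
            # -32602 is the JSON-RPC "invalid params" code.
            reply["error"] = {"code": -32602, "message": "Unknown tool"}
        else:
            output = tool["fn"](**params.get("arguments", {}))
            reply["result"] = {"content": [{"type": "text", "text": json.dumps(output)}]}
    else:
        # -32601 is the JSON-RPC "method not found" code.
        reply["error"] = {"code": -32601, "message": "Method not found"}
    return json.dumps(reply)


call = {
    "jsonrpc": "2.0",
    "id": 1,
    "method": "tools/call",
    "params": {"name": "get_repos", "arguments": {"username": "octocat"}},
}
response = json.loads(handle(json.dumps(call)))
print(response["result"]["content"][0]["text"])  # ["octocat/example-repo"]
```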

Common Questions

Who authors MCP Servers?

Anyone can create an MCP Server implementation. Often, service providers themselves will make their own official implementations. For example, AWS might release an official MCP Server with tools for their various services.

How is this different from calling APIs directly?

When you call a service's API directly, you still have to write the tool schemas and function implementations yourself. MCP Servers provide those tool schemas and functions already defined for you, saving you development time.
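To see how little is left on your side, consider a minimal sketch that takes the tool definitions an MCP Server returns and reshapes them for Claude. MCP names the schema field inputSchema, while Claude's tool definitions use input_schema. The to_claude_tool helper and the sample server result are hypothetical.

```python
def to_claude_tool(mcp_tool: dict) -> dict:
    """Hypothetical adapter: MCP tool definition -> Claude tool definition."""
    return {
        "name": mcp_tool["name"],
        # The description is optional in an MCP tool definition.
        "description": mcp_tool.get("description", ""),
        "input_schema": mcp_tool["inputSchema"],
    }


# Assumed sample of the result a server might return for tools/list.
tools_list_result = {
    "tools": [
        {
            "name": "search_issues",
            "description": "Search GitHub issues and pull requests.",
            "inputSchema": {
                "type": "object",
                "properties": {"query": {"type": "string"}},
                "required": ["query"],
            },
        }
    ]
}

claude_tools = [to_claude_tool(tool) for tool in tools_list_result["tools"]]
print([tool["name"] for tool in claude_tools])  # ['search_issues']
```

The adapter stays the same size whether the server exposes one tool or a hundred.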

[Figure: Question-and-answer table covering who authors MCP Servers, how they differ from calling an API directly, and how they differ from tool use.]

Isn't MCP just the same as tool use?

This is a common misconception. MCP Servers and tool use are complementary but different concepts. Tool use is about Claude requesting function calls to accomplish tasks. MCP is about who provides those functions: instead of writing them yourself, you use implementations that someone else has already packaged in an MCP Server.
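A small sketch can separate the two ideas. The same tool_use block from Claude is answered twice: once by a function you wrote and once by forwarding the call to an MCP Server. Every function below, the block's id, and the username argument are hypothetical, and the server is faked in-process.

```python
import json


def my_get_repos(username: str) -> list[str]:
    # Hypothetical code that you wrote and maintain.
    return [f"{username}/example-repo"]


def run_locally(name: str, arguments: dict) -> str:
    functions = {"get_repos": my_get_repos}
    return json.dumps(functions[name](**arguments))


def fake_mcp_server(params: dict) -> dict:
    # Hypothetical stand-in for code someone else wrote; returns a tools/call result.
    repos = [params["arguments"]["username"] + "/example-repo"]
    return {"content": [{"type": "text", "text": json.dumps(repos)}]}


def run_via_mcp(name: str, arguments: dict) -> str:
    result = fake_mcp_server({"name": name, "arguments": arguments})
    return result["content"][0]["text"]


def answer(tool_use: dict, run) -> dict:
    # Tool use: execute Claude's request and wrap the output for the next message.
    return {
        "type": "tool_result",
        "tool_use_id": tool_use["id"],
        "content": run(tool_use["name"], tool_use["input"]),
    }


# Assumed example of a tool_use block returned by Claude.
tool_use = {
    "type": "tool_use",
    "id": "toolu_example",
    "name": "get_repos",
    "input": {"username": "octocat"},
}

print(answer(tool_use, run_locally) == answer(tool_use, run_via_mcp))  # True
```

From Claude's side the two paths look identical; only the location of the implementation changes.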

The key insight is that MCP Servers come with tool schemas and functions already defined, while tool use without MCP requires you to author both yourself. Either way Claude is using tools, but MCP dramatically reduces the code you have to write, test, and maintain.