Introducing Retrieval Augmented Generation

Lesson 33 · 3 min

Retrieval Augmented Generation (RAG) is a technique that helps you work with large documents by breaking them into smaller pieces and only feeding Claude the most relevant chunks for each question. Instead of overwhelming the model with an entire 800-page financial report, RAG lets you extract just the sections that matter for answering specific queries.

The Problem with Large Documents

When you want to ask Claude specific questions about a massive document, you face a fundamental challenge: how do you get the right information to Claude without exceeding its token limit or degrading the quality of its answers?

[Figure: A private financial report of 800+ pages, with sections such as Executive Summary, Risk Factors, and Future Outlook.]

Consider asking "What risk factors does this company have?" about a lengthy financial document. The document contains the answer, but Claude can only use it if the relevant content is included in the prompt.

Option 1: Include Everything in the Prompt

The straightforward approach is to extract all of the text from the document and stuff it into a single prompt:

[Figure: A prompt reading "Answer the user's question about the financial document." with the whole report inside financial_document tags.]
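Here is a minimal sketch of what building that prompt might look like. The instruction sentence and the financial_document tags come from the example prompt; the function name, the user_question tags around the question, the exact layout, and the placeholder report text are assumptions for illustration.

```python
def build_full_document_prompt(question: str, document_text: str) -> str:
    """Hypothetical helper: put the question and the entire document in one prompt."""
    # Assumption: the question gets its own user_question tags, ahead of the document.
    return (
        "Answer the user's question about the financial document.\n\n"
        f"<user_question>\n{question}\n</user_question>\n\n"
        f"<financial_document>\n{document_text}\n</financial_document>"
    )


# Placeholder text standing in for everything extracted from the report.
report_text = "Executive Summary\n(text)\nRisk Factors\n(text)\nFuture Outlook\n(text)"

prompt = build_full_document_prompt(
    "What risk factors does this company have?", report_text
)
print(prompt)
```

Notice that every section goes into the prompt, whether or not it has anything to do with the question.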

This method has serious limitations:

  • Hard token limits mean very long documents simply won't fit
  • Claude becomes less effective with extremely long prompts
  • Larger prompts cost more money and take longer to process
  • Answer quality degrades when the relevant passage is buried in unrelated text
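A rough back-of-the-envelope estimate shows why the token limit matters for an 800-page report. The words-per-page figure below is an assumed value for illustration, while the tokens-per-word ratio and the token limit are those of the latest Claude models; real numbers depend on the document, the tokenizer, and the model you use.

```python
WORDS_PER_PAGE = 500      # assumption: a fairly dense page of prose
TOKENS_PER_WORD = 1.8     # current tokenizer: 1M tokens is roughly 555k words
TOKEN_LIMIT = 1_000_000   # context window of the latest models; check the docs for your model


def estimate_tokens(pages: int) -> int:
    """Hypothetical helper: approximate the token count of a document from its page count."""
    return round(pages * WORDS_PER_PAGE * TOKENS_PER_WORD)


def fits_in_prompt(pages: int) -> bool:
    """Return True if the estimated document size is within the limit."""
    return estimate_tokens(pages) <= TOKEN_LIMIT


print(estimate_tokens(800))  # 720000
print(fits_in_prompt(800))   # True
```

With these numbers, the report fits, but it takes up more than 70% of the limit before you even add the question or leave room for the answer.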

Option 2: Break Documents into Chunks

RAG takes a more selective approach: it preprocesses documents into manageable pieces ahead of time, then retrieves only the relevant chunks for each question.

[Figure: The financial report split into six chunks, such as "Auditor's Report", "Key Performance Indicators", and "Market Data".]

Here's how it works:

  1. Split the document into smaller chunks (Strategy Outlook, Risk Factors, Balance Sheet, etc.)
  2. When a user asks a question, analyze what they're looking for
  3. Find the chunks most relevant to their question
  4. Include only those relevant chunks in the prompt to Claude

[Figure: The user's question and only the relevant chunks (out of the six) go into a prompt with user_question and financial_document tags.]

For a question about company risks, the system would identify and retrieve the "Risk Factors" chunk, giving Claude focused, relevant context instead of the entire document.
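Steps 2 through 4 can be sketched in a few lines, assuming the document has already been split into titled chunks. The lesson doesn't prescribe a search method here, so this sketch swaps in simple keyword overlap as a stand-in. The function names, the stopword list, top_k, and the placeholder chunk text are all hypothetical.

```python
import re

# Assumption: a tiny stopword list, just enough for this example.
STOPWORDS = {"a", "about", "and", "does", "for", "have", "the", "this", "what"}


def keywords(text: str) -> set[str]:
    """Step 2: reduce text to a set of lowercase words, minus stopwords."""
    return set(re.findall(r"[a-z0-9]+", text.lower())) - STOPWORDS


def retrieve(question: str, chunks: dict[str, str], top_k: int = 2) -> list[str]:
    """Step 3: return titles of up to top_k chunks sharing the most keywords with the question."""
    wanted = keywords(question)
    scores = {
        title: len(wanted & keywords(f"{title} {body}"))
        for title, body in chunks.items()
    }
    ranked = sorted(scores, key=scores.get, reverse=True)
    # Drop chunks with no overlap at all, even if fewer than top_k remain.
    return [title for title in ranked[:top_k] if scores[title] > 0]


def build_rag_prompt(question: str, chunks: dict[str, str]) -> str:
    """Step 4: include only the retrieved chunks in the prompt."""
    context = "\n\n".join(
        f"{title}\n{chunks[title]}" for title in retrieve(question, chunks)
    )
    return (
        "Answer the user's question about the financial document.\n\n"
        f"<user_question>\n{question}\n</user_question>\n\n"
        f"<financial_document>\n{context}\n</financial_document>"
    )


# Placeholder chunks standing in for the output of step 1.
chunks = {
    "Strategy Outlook": "Placeholder text about expansion plans for next year.",
    "Risk Factors": "Placeholder text about supply chain risk and currency risk.",
    "Balance Sheet": "Placeholder text about assets, liabilities, and equity.",
}

question = "What risk factors does this company have?"
print(retrieve(question, chunks))  # ['Risk Factors']
print(build_rag_prompt(question, chunks))
```

Keyword overlap only matches exact words: a question about "threats to the business" would miss the "Risk Factors" chunk entirely. That gap is why the choice of search mechanism matters so much in practice.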

Benefits of RAG

  • Claude can focus on only the most relevant content
  • It scales to documents too large to fit in a single prompt
  • It works across document collections, not just single files
  • Smaller prompts mean faster processing and lower costs

Challenges with RAG

RAG introduces complexity that you need to manage:

  • You need a preprocessing step to chunk documents
  • You need a search mechanism to find the relevant chunks
  • Retrieved chunks might not contain all the context needed to answer the question
  • There are many ways to chunk text, and you have to decide which works best

You can chunk documents by equal portions, by headers and sections, by semantic meaning, or other strategies. Each approach has tradeoffs you'll need to evaluate for your specific use case.
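As a rough illustration, here is one way the first two strategies could look. The function names, measuring size in words, the overlap parameter, the "Preamble" label, and the idea of passing in a known set of header lines are all assumptions, not a prescribed method.

```python
def chunk_by_size(text: str, size: int, overlap: int = 0) -> list[str]:
    """Hypothetical helper: split text into chunks of up to `size` words.

    Assumption: consecutive chunks share `overlap` words, so text near a
    boundary appears in both chunks.
    """
    if not 0 <= overlap < size:
        raise ValueError("overlap must be non-negative and smaller than size")
    words = text.split()
    chunks = []
    for start in range(0, len(words), size - overlap):
        chunks.append(" ".join(words[start:start + size]))
        if start + size >= len(words):
            break  # the last word is already covered
    return chunks


def chunk_by_header(text: str, headers: set[str]) -> dict[str, str]:
    """Hypothetical helper: group non-blank lines under the most recent header line."""
    sections: dict[str, list[str]] = {}
    current = "Preamble"  # assumed label for text before the first header
    for raw_line in text.splitlines():
        line = raw_line.strip()
        if line in headers:
            current = line
        elif line:
            sections.setdefault(current, []).append(line)
    return {title: "\n".join(lines) for title, lines in sections.items()}


print(chunk_by_size("a b c d e f g", size=4, overlap=1))  # ['a b c d', 'd e f g']

sample = "Risk Factors\nPlaceholder risk text.\nBalance Sheet\nPlaceholder asset text."
print(chunk_by_header(sample, {"Risk Factors", "Balance Sheet"}))
```

Equal portions work on any text but can cut a sentence or table in half; overlap softens that at the cost of some duplication. Header-based chunks keep each topic together, but they depend on the document having reliable headers, and sections can vary widely in length.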

When to Use RAG

RAG shines when users ask specific questions about large documents or document collections, and each answer needs only a small portion of the content. The extra preprocessing pays off when your content no longer fits in a single prompt, when you want faster responses, or when you need to control costs across many queries.
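To get a feel for the cost argument, you can compare total input tokens for both options over many queries. Every number below is a made-up assumption, and the sketch ignores the cost of chunking, search, and any prompt caching.

```python
def total_input_tokens(queries: int, context_tokens: int, overhead_tokens: int = 200) -> int:
    """Hypothetical helper: input tokens sent if each query carries the same context.

    Assumption: overhead_tokens covers the instructions and the question.
    """
    return queries * (context_tokens + overhead_tokens)


QUERIES = 1_000            # assumed number of questions
DOCUMENT_TOKENS = 100_000  # assumed size of a document that still fits in one prompt
CHUNK_TOKENS = 1_000       # assumed size of one chunk
CHUNKS_PER_QUERY = 3       # assumed number of chunks retrieved per question

full_document = total_input_tokens(QUERIES, DOCUMENT_TOKENS)
rag = total_input_tokens(QUERIES, CHUNK_TOKENS * CHUNKS_PER_QUERY)

print(full_document)  # 100200000
print(rag)            # 3200000
```

With these assumed values, RAG sends roughly 30 times fewer input tokens. With a short document or only a handful of questions, the absolute savings shrink and may not justify the extra machinery.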

The key is deciding whether the overhead of implementing chunking, search, and retrieval is worth it for your particular application. Sometimes the simple "dump everything in a prompt" approach works fine; other times, RAG is essential to keeping your system practical, fast, and affordable.