Tools let Claude access information from the outside world, addressing one of its key limitations. By default, Claude can draw only on its training data and the text you send it, so it can't provide current information like today's weather or recent news.

[Figure: A chat app asks Claude about the weather in San Francisco, and Claude replies that it has no up-to-date weather information.]

When a user asks "What's the weather in San Francisco, California?" Claude will typically respond with "I'm sorry, but I don't have access to up-to-date weather information." Tools fix this problem by creating a bridge between Claude and external data sources.

How Tool Use Works

Tool use is a back-and-forth exchange of four messages between your server and Claude:

[Figure: Diagram of the four messages exchanged between our server and Claude during tool use, described step by step below.]

  1. Initial Request: You send Claude a question along with instructions on how to request extra data
  2. Tool Request: Claude analyzes the question and asks for the specific external data it needs
  3. Data Retrieval: Your server runs code to fetch the requested data and sends the result back to Claude
  4. Final Response: Claude uses the external data to provide a complete, informed answer
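
The four steps above can be sketched as a small loop. This is a minimal sketch of the control flow only: run_tool_flow, stub_model, the role/kind/content message fields, and the headline data are all hypothetical, and the stub stands in for a real call to Claude.

```python
def run_tool_flow(question, instructions, ask_model, fetch_data):
    """Run the four-step exchange. Message fields here are hypothetical."""
    # Step 1: send the question plus instructions on how to request data.
    messages = [{"role": "user", "kind": "text", "content": question}]
    reply = ask_model(messages, instructions)

    # Step 2: the model asks for external data instead of answering.
    while reply["kind"] == "tool_request":
        messages.append(reply)
        # Step 3: the server fetches the data and sends it back.
        data = fetch_data(reply["content"])
        messages.append({"role": "user", "kind": "tool_result", "content": data})
        reply = ask_model(messages, instructions)

    # Step 4: a plain text reply is the final answer.
    return reply["content"]


def stub_model(messages, instructions):
    """Hypothetical stand-in for Claude with scripted behavior."""
    last = messages[-1]
    if last["kind"] == "tool_result":
        text = f"Answer based on: {last['content']}"
        return {"role": "assistant", "kind": "text", "content": text}
    return {"role": "assistant", "kind": "tool_request", "content": "latest_headline"}


# Placeholder data source, not real news.
FAKE_DATA = {"latest_headline": "placeholder headline"}

answer = run_tool_flow(
    "What's in the news?",
    "You may request 'latest_headline'.",
    stub_model,
    lambda key: FAKE_DATA[key],
)
print(answer)  # Answer based on: placeholder headline
```

The sketch uses a while loop rather than a single if, so it skips the fetch when no data is needed and repeats it when the model asks more than once.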

Weather Example in Practice

Here's how the tool use flow works for a weather query:

[Figure: Diagram of the four messages between our server and Claude for a weather query, described step by step below.]

When a user asks about the weather, your initial request to Claude includes both the question and details on how to request current weather data. Claude recognizes that it needs live weather information and asks your server to get it. Your server calls a weather API and sends the result back to Claude. Finally, Claude combines the original question with the fresh weather data to give an accurate, current answer.
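
To make this exchange concrete, here is a rough sketch of what each of the four messages might carry. The field names follow the Messages API. The get_weather tool name, the call_1 id, call_weather_api, and the weather values are placeholders for illustration, and Claude's two replies are simulated rather than generated.

```python
import json


def call_weather_api(location):
    """Hypothetical stand-in for a real weather API; values are placeholders."""
    return {"location": location, "temperature_f": 60, "conditions": "cloudy"}


# Message 1 (server to Claude): the question and how to request weather data.
# (model and max_tokens are left out of this sketch)
initial_request = {
    "messages": [
        {"role": "user", "content": "What's the weather in San Francisco, California?"}
    ],
    "tools": [
        {
            "name": "get_weather",
            "description": "Get current weather for a location",
            "input_schema": {
                "type": "object",
                "properties": {"location": {"type": "string"}},
                "required": ["location"],
            },
        }
    ],
}

# Message 2 (Claude to server): simulated request naming a tool and its input.
tool_request = {
    "type": "tool_use",
    "id": "call_1",
    "name": "get_weather",
    "input": {"location": "San Francisco, California"},
}

# Message 3 (server to Claude): the fetched data, tagged with the request id.
weather = call_weather_api(tool_request["input"]["location"])
tool_response = {
    "type": "tool_result",
    "tool_use_id": tool_request["id"],
    "content": json.dumps(weather),
}

# Message 4 (Claude to server): simulated answer built from the returned data.
data = json.loads(tool_response["content"])
final_response = (
    f"It is {data['temperature_f']}F and {data['conditions']} in {data['location']}."
)
print(final_response)  # It is 60F and cloudy in San Francisco, California.
```

Only your server ever calls the weather API. Echoing the id as tool_use_id in message 3 tells Claude which request the data answers.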

Implementation Challenges

Tool use can feel confusing because the order in which you write the code doesn't match the order in which it runs. Each step of the flow depends on a different piece of code:

[Figure: Tool use flow marked with the code for each step, in order: JSON schema, ToolUse part, tool function, ToolResult part.]

In practice, you often build these pieces in this order:

  1. Write the tool function
  2. Create a JSON schema that describes the function and its inputs
  3. Handle the ToolUse and ToolResult parts
  4. Include the schema with your request
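
The list above can be sketched in the order you would write it, with comments noting when each piece comes into play at run time. The ToolUse and ToolResult classes, their fields, the wrapper keys around the JSON schema, the function names, and the weather values are assumptions for illustration; check your API's documentation for the exact shapes.

```python
import json
from dataclasses import dataclass


# Written first, runs third: the tool function (hypothetical placeholder data).
def get_weather(location):
    return {"location": location, "temperature_f": 60}


# Written second, used first: a JSON schema describing the function's input.
# The wrapper keys (name, description, input_schema) are assumed.
GET_WEATHER_SCHEMA = {
    "name": "get_weather",
    "description": "Get the current weather for a location.",
    "input_schema": {
        "type": "object",
        "properties": {
            "location": {"type": "string", "description": "City and state"}
        },
        "required": ["location"],
    },
}


# Written third: hypothetical ToolUse (arrives second) and ToolResult (sent fourth).
@dataclass
class ToolUse:
    id: str
    name: str
    input: dict


@dataclass
class ToolResult:
    tool_use_id: str
    content: str
    is_error: bool = False


TOOL_FUNCTIONS = {"get_weather": get_weather}


def handle_tool_use(part):
    """Run the requested tool and wrap its output in a ToolResult."""
    func = TOOL_FUNCTIONS.get(part.name)
    if func is None:
        return ToolResult(part.id, f"Unknown tool: {part.name}", is_error=True)
    return ToolResult(part.id, json.dumps(func(**part.input)))


# Written last, runs first: attach the schema to the outgoing request.
def build_request(question):
    return {
        "messages": [{"role": "user", "content": question}],
        "tools": [GET_WEATHER_SCHEMA],
    }


request = build_request("What's the weather in San Francisco, California?")
# Simulated ToolUse part, standing in for Claude's reply.
result = handle_tool_use(
    ToolUse("call_1", "get_weather", {"location": "San Francisco, California"})
)
print(result.content)
```

Writing the function first makes the schema easier to get right, since the schema's property names must match the function's parameter names for func(**part.input) to work.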

This jumping between parts of the implementation is why tool use seems complex at first. The key is that each step in the logical flow needs its own piece of code, and you'll build those pieces in a different order from the one in which they run.

In the following videos, we'll implement tool use step by step, referring back to this flow diagram often to keep track of which piece we're building.