After creating your tool function, the next step is writing a JSON schema to describe it. This schema tells Claude what arguments your function expects and how to supply them. The configuration might look intimidating at first, but it's straightforward once you understand the process.

Understanding JSON Schema

JSON Schema wasn't invented for AI tools; it has been around for years as a standard way to describe and validate JSON data. A tool specification builds on it and has two main parts: the name and description at the top, and the JSON Schema itself, which describes the function's arguments.

[Figure: A get_weather toolSpec with its name and description boxed at the top and an inputSchema requiring "location" boxed below.]

The top section contains the tool's name and description, which help Claude decide when to use the tool. The bottom section, inputSchema, lists each argument, its type, and whether it is required.
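
Here's a minimal sketch of those two parts for get_weather. The description wording is a hypothetical placeholder, and nesting the schema under a "json" key inside inputSchema is an assumption, so check the exact shape your API expects.

```python
# Top section: helps Claude decide when to use the tool.
# The description text is a hypothetical placeholder.
header = {
    "name": "get_weather",
    "description": "Get the current weather for a location.",
}

# Bottom section: plain JSON Schema describing the function's arguments.
arguments_schema = {
    "type": "object",
    "properties": {"location": {"type": "string"}},
    "required": ["location"],
}

# Assumption: the schema sits under a "json" key inside inputSchema.
tool = {"toolSpec": {**header, "inputSchema": {"json": arguments_schema}}}
```

Only arguments_schema is JSON Schema in the strict sense; the name and description around it belong to the tool specification.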

Creating a JSON Schema: Step-by-Step

Here's the simplest way to create a JSON schema for any function:

Step 1: Write a Dictionary with Sample Data

Create a dictionary with one key for each of your function's parameters, and give each key a realistic sample value. For example, if you have a function like this:

```python
def process_data(ids, profile, primary_id, value):
    pass
```

Create a dictionary with sample values:

[Figure: Dictionary for process_data, where "ids" is a list containing 1, "profile" has "active" set to True, "primary_id" is "abc", and "value" is 20.]
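
A sketch of that dictionary in code, using the same sample values. The variable name sample is hypothetical, and the signature check at the end is an optional extra rather than part of the step.

```python
import inspect


def process_data(ids, profile, primary_id, value):
    pass


# "sample" is a hypothetical name: one key per parameter, each with a sample value.
sample = {
    "ids": [1],
    "profile": {"active": True},
    "primary_id": "abc",
    "value": 20,
}

# Optional check: bind() raises TypeError if a key is missing or unexpected.
bound = inspect.signature(process_data).bind(**sample)
```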

Step 2: Convert to JSON

Convert your Python dictionary to valid JSON. In this example the only change is that Python's True becomes JSON's true. In general, False also becomes false, None becomes null, and strings must use double quotes.

[Figure: The Step 1 dictionary as JSON, with the same values ("ids" containing 1, "primary_id" "abc", "value" 20) except that "active" is now lowercase true.]
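
One way to avoid converting by hand is the standard library's json module. This sketch assumes every sample value is JSON-serializable; the variable names are hypothetical.

```python
import json

# Hypothetical name for the Step 1 dictionary.
sample = {
    "ids": [1],
    "profile": {"active": True},
    "primary_id": "abc",
    "value": 20,
}

# json.dumps handles True -> true, None -> null, and double quotes.
sample_json = json.dumps(sample)
print(sample_json)
# {"ids": [1], "profile": {"active": true}, "primary_id": "abc", "value": 20}
```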

Step 3: Use an Online Converter

Search for "JSON to JSON Schema converter" and use one of the many free online tools. Paste your JSON data and let it generate the schema automatically.

[Figure: An online JSON to JSON Schema converter, with the sample JSON pasted in, a Generate Schema button, and the inferred schema below it.]

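The converter infers a type for each value in your sample data and builds the schema from those types. Because it only sees one example, review the types and required fields it produces. Remove any $schema declarations from the output; you don't need them.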
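
To see roughly what such a converter does, here's a simplified sketch. The infer_schema helper is hypothetical and makes three assumptions a real tool may not share: every numeric value maps to "number", the first list element determines the item type, and every key is required.

```python
def infer_schema(value):
    """Hypothetical helper: infer a JSON Schema from one sample value."""
    if value is None:
        return {"type": "null"}
    # bool is a subclass of int in Python, so it must be checked first.
    if isinstance(value, bool):
        return {"type": "boolean"}
    # Assumption: ints and floats both map to "number".
    if isinstance(value, (int, float)):
        return {"type": "number"}
    if isinstance(value, str):
        return {"type": "string"}
    if isinstance(value, list):
        schema = {"type": "array"}
        if value:
            # Assumption: the first element represents every element.
            schema["items"] = infer_schema(value[0])
        return schema
    if isinstance(value, dict):
        return {
            "type": "object",
            "properties": {key: infer_schema(item) for key, item in value.items()},
            # Assumption: every key in the sample is required.
            "required": list(value),
        }
    raise TypeError(f"Not a JSON value: {value!r}")


schema = infer_schema(
    {"ids": [1], "profile": {"active": True}, "primary_id": "abc", "value": 20}
)
```

If your function has optional arguments, delete their names from the "required" list afterward, since nothing in the sample data marks them as optional.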

Step 4: Add Descriptions

The most important step is adding a detailed description to each property. A type only tells Claude the shape of a value; the description tells it what the argument means and how to fill it in.

[Figure: A JSON schema in which the ids array of numbers and the primary_id string each gain a "description" key, shown with "..." as a placeholder.]
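
A small sketch of this step for the same two properties. Since process_data has no real behavior here, both description strings are hypothetical and only illustrate where the key goes.

```python
schema = {
    "type": "object",
    "properties": {
        "ids": {"type": "array", "items": {"type": "number"}},
        "primary_id": {"type": "string"},
    },
}

# Hypothetical wording: replace with what your arguments actually mean.
descriptions = {
    "ids": "Numeric IDs of the records to process, for example [1].",
    "primary_id": "Identifier of the main record, for example 'abc'.",
}

# "description" sits next to "type" inside each property.
for name, text in descriptions.items():
    schema["properties"][name]["description"] = text
```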

Writing Good Descriptions

When writing descriptions for your tools and properties, follow these best practices:

  • Explain what the tool does, when to use it, and what it returns
  • Aim for 3-4 sentences in your tool description
  • Describe each property in detail, including its meaning, expected format, and an example value
  • If you're stuck, paste your function into Claude and ask it to write descriptions for you
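
Two of these practices can be checked mechanically. The review_descriptions helper in this sketch is hypothetical, and it assumes a rough sentence count (splitting on ending punctuation followed by whitespace) is good enough; it can't judge whether the wording is actually helpful.

```python
import re


def review_descriptions(tool_description, schema):
    """Hypothetical helper: list description gaps worth fixing."""
    issues = []

    # Assumption: a sentence ends with ., ! or ? followed by whitespace.
    parts = re.split(r"(?<=[.!?])\s+", tool_description.strip())
    sentence_count = len([part for part in parts if part])
    if not 3 <= sentence_count <= 4:
        issues.append(f"tool description has {sentence_count} sentence(s); aim for 3-4")

    # Flag top-level properties with a missing or empty description.
    for name, prop in schema.get("properties", {}).items():
        if not prop.get("description"):
            issues.append(f"property '{name}' has no description")

    return issues


issues = review_descriptions(
    "Gets the weather.",
    {"type": "object", "properties": {"location": {"type": "string"}}},
)
```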

Here's an example of a well-described tool schema:

[Figure: JSON Schema for get_weather, returning temperature, conditions, and humidity, with a required "location" such as "London,UK".]

Notice how the description explains what the weather tool does, when to use it, and what data it returns, and how it gives specific examples of valid location formats.
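
Written out as code, descriptions in that spirit might look like the sketch below. The return values and the "London,UK" format come from the example; the exact wording is hypothetical.

```python
# Hypothetical wording, one sentence per job.
what_it_does = "Gets the current weather for a given location."
when_to_use = "Use it when the user asks about weather in a specific place."
what_it_returns = "Returns the temperature, conditions, and humidity."
tool_description = " ".join([what_it_does, when_to_use, what_it_returns])

location_schema = {
    "type": "object",
    "properties": {
        "location": {
            "type": "string",
            # Hypothetical wording: states the format and gives an example.
            "description": "City and country separated by a comma, such as 'London,UK'.",
        }
    },
    "required": ["location"],
}
```

Drafting the what, when, and returns sentences separately makes it easy to notice when one is missing.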

Putting It All Together

Your final result should follow this structure: a toolSpec containing the name, the description, and an inputSchema with the detailed argument specifications:

[Figure: The get_weather toolSpec, with a name, a multi-sentence description, and an inputSchema with a required location string.]
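
If you define several tools, a small helper can handle the final assembly, including dropping the $schema declaration. In this sketch, build_tool_spec and the description text are hypothetical, and the "json" key inside inputSchema is an assumption to verify against your API's documentation.

```python
import json


def build_tool_spec(name, description, schema):
    """Hypothetical helper: wrap an argument schema in a toolSpec."""
    # Copy the schema without its top-level $schema declaration.
    cleaned = {key: item for key, item in schema.items() if key != "$schema"}
    return {
        "toolSpec": {
            "name": name,
            "description": description,
            # Assumption: the schema sits under a "json" key.
            "inputSchema": {"json": cleaned},
        }
    }


# Stand-in for converter output after descriptions were added (hypothetical wording).
converter_output = {
    "$schema": "http://json-schema.org/draft-07/schema#",
    "type": "object",
    "properties": {
        "location": {"type": "string", "description": "A place such as 'London,UK'."}
    },
    "required": ["location"],
}

spec = build_tool_spec(
    "get_weather",
    "Gets the current weather for a location. Use it for weather questions. "
    "Returns temperature, conditions, and humidity.",
    converter_output,
)
print(json.dumps(spec, indent=2))
```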

The schema acts as a contract between your code and Claude: when Claude decides to use your tool, the schema tells it what information to provide and in what format. The clearer that contract is, the more reliable tool use becomes.
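
Your code can hold up its side of the contract by checking incoming arguments against the same schema before calling the function. The check_arguments helper below is a hypothetical, partial check that only covers required keys and top-level types; it is not a full JSON Schema validator.

```python
# Simplified mapping from JSON Schema types to Python types (assumption).
JSON_TYPES = {
    "string": str,
    "boolean": bool,
    "integer": int,
    "number": (int, float),
    "array": list,
    "object": dict,
}


def check_arguments(schema, arguments):
    """Hypothetical helper: report missing keys and top-level type mismatches."""
    problems = [
        f"missing required argument '{name}'"
        for name in schema.get("required", [])
        if name not in arguments
    ]
    for name, value in arguments.items():
        expected = schema.get("properties", {}).get(name, {}).get("type")
        # Skip properties whose type this sketch does not cover.
        if not isinstance(expected, str) or expected not in JSON_TYPES:
            continue
        matches = isinstance(value, JSON_TYPES[expected])
        # bool is a subclass of int in Python, but JSON treats them separately.
        if expected in ("integer", "number") and isinstance(value, bool):
            matches = False
        if not matches:
            problems.append(f"'{name}' should be of type {expected}")
    return problems


weather_schema = {
    "type": "object",
    "properties": {"location": {"type": "string"}},
    "required": ["location"],
}

print(check_arguments(weather_schema, {"location": "London,UK"}))  # []
```

For production use, a dedicated JSON Schema validation library would also cover nested objects, array items, and other keywords.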