Making your first API request to AWS Bedrock requires three essential components: a Bedrock Runtime Client to connect to the service, a Model ID to specify which model you want to run, and a User Message containing the text you want to feed into the model.

Setting Up the Bedrock Client

The client signs every request with your AWS credentials, so configure them before you start. Install the AWS CLI, then run aws configure or use another option from the AWS guide to CLI credentials. Without credentials, your first request fails with NoCredentialsError.

Install boto3 with pip install boto3. Then create a client to connect to the Bedrock runtime service:

python
import boto3

client = boto3.client("bedrock-runtime", region_name="us-west-2")
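
Creating the client succeeds even when no credentials are configured, so a missing setup only surfaces on the first request. Here is a minimal sketch of an earlier check, assuming a hypothetical helper named has_credentials that receives a boto3 session:

```python
def has_credentials(session):
    """Hypothetical helper: report whether boto3 found any AWS credentials."""
    # get_credentials() returns None when no credentials can be located.
    return session.get_credentials() is not None
```

You would call it as has_credentials(boto3.Session()). It only tells you that credentials exist, not that they are valid or allowed to use Bedrock.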

Understanding Model IDs and Regional Availability

Here's where things get tricky. Not every model is available in every AWS region. If you request a model that isn't hosted in your client's region, you'll get a cryptic error suggesting the model doesn't exist, even though the same model ID works elsewhere.

[Figure: A request to run model ID "anthropic.claude-v1" arrives at the AWS region us-west-2, where that model is named Claude Sonnet.]

For example, if Claude Sonnet is available in us-west-2 but you're making requests from us-east-1, your request will fail.

[Figure: A request to run model ID "anthropic.claude-v1" returns an error in us-east-1, which does not host the model; the model is hosted in us-west-2.]
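
One way to diagnose this error is to ask a region which models it lists. This minimal sketch assumes a hypothetical helper named model_in_region and a client for the "bedrock" service, which handles model metadata and is separate from the "bedrock-runtime" client that runs models:

```python
def model_in_region(bedrock, model_id):
    """Hypothetical helper: check whether the client's region lists model_id."""
    # Assumption: bedrock is a boto3 client for the "bedrock" service.
    response = bedrock.list_foundation_models()
    return any(
        summary["modelId"] == model_id
        for summary in response["modelSummaries"]
    )
```

To compare regions, pass in boto3.client("bedrock", region_name="us-east-1") and then the same client for us-west-2. A listed model may still require extra access or an inference profile before you can call it.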

Using Inference Profiles

Inference profiles solve the regional availability problem by automatically routing your requests to a region where your chosen model is actually hosted.

[Figure: Example inference profile named US Anthropic Claude Sonnet, with profile ID us.profile.claude-v1 and model ID anthropic.claude-v1.]

Instead of tracking which models are in which regions, you can use an inference profile, which records the regions that host the model, such as us-west-2 and us-east-2.

[Figure: A request to run inference profile "us.profile.claude-v1" in us-east-1 is routed to anthropic.claude-v1 in us-west-2.]

When you pass an inference profile ID in place of a model ID, AWS routes the request to one of the regions that host the model, even if you're connecting from a different region. The profile itself must be available in the region you connect from.
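
To see where a profile can send your requests, you can read the regions out of the model ARNs it contains. A minimal sketch, assuming a hypothetical helper named profile_regions and a boto3 client for the "bedrock" service:

```python
def profile_regions(bedrock, profile_id):
    """Hypothetical helper: list the regions an inference profile routes to."""
    # Assumption: bedrock is a boto3 client for the "bedrock" service.
    profile = bedrock.get_inference_profile(inferenceProfileIdentifier=profile_id)
    # ARNs look like arn:partition:service:region:account:resource,
    # so the region is the fourth colon-separated field.
    regions = {model["modelArn"].split(":")[3] for model in profile["models"]}
    # Skip any ARN whose region field is empty.
    return sorted(region for region in regions if region)
```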

To find inference profile IDs, open the AWS Bedrock console and look under "Cross-region inference". The main model catalog page shows model IDs, not profile IDs.

[Figure: The Cross-region inference page in the AWS Bedrock console, listing inference profiles with a copy button beside each profile ID.]

Copy the inference profile ID for your chosen model. The examples in this course use Claude Haiku 4.5, whose inference profile ID is us.anthropic.claude-haiku-4-5-20251001-v1:0:

python
model_id = "us.anthropic.claude-haiku-4-5-20251001-v1:0"
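
If you'd rather look up profile IDs from code than from the console, one option is to page through the available profiles and filter them. This sketch assumes a hypothetical helper named find_profile_ids, a plain substring match on the ID, and a boto3 client for the "bedrock" service:

```python
def find_profile_ids(bedrock, keyword):
    """Hypothetical helper: return profile IDs that contain keyword."""
    # Assumption: bedrock is a boto3 client for the "bedrock" service.
    matches = []
    params = {}
    while True:
        page = bedrock.list_inference_profiles(**params)
        for profile in page["inferenceProfileSummaries"]:
            if keyword in profile["inferenceProfileId"]:
                matches.append(profile["inferenceProfileId"])
        # A nextToken means more results remain; send it back to get them.
        token = page.get("nextToken")
        if not token:
            return matches
        params["nextToken"] = token
```

Calling it with the keyword "haiku" narrows the results to Claude Haiku profiles visible from your client's region.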

Creating User Messages

User messages have a specific structure that might look overly complex at first, but there's a good reason for it:

python
user_message = {
    "role": "user",
    "content": [
        {"text": "What's 1+1?"}
    ]
}

The content is a list because a single message can hold several blocks of different types, such as text, images, or other media. This structure lets you send multimodal requests.

[Figure: A user message whose content list holds an image block (format png, with source bytes), followed by the text "What's in this image?".]
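
In code, a message that pairs an image with a question might look like this minimal sketch. The helper name image_message is hypothetical, and the image is assumed to be a PNG:

```python
def image_message(image_bytes, question):
    """Hypothetical helper: build a user message with an image and a question."""
    return {
        "role": "user",
        "content": [
            # Assumption: the bytes are PNG data; change "format" otherwise.
            {"image": {"format": "png", "source": {"bytes": image_bytes}}},
            # The text block follows the image in the same content list.
            {"text": question},
        ],
    }
```

Read the file in binary mode and pass the raw bytes along with a question like "What's in this image?".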

Making the Request

Now you can make your API call using the converse method:

python
response = client.converse(
    modelId=model_id,
    messages=[user_message]
)

The response contains a lot of metadata. To get just the generated text, navigate through the nested structure:

python
# Print the text of the first content block in the model's reply
print(response["output"]["message"]["content"][0]["text"])
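
Indexing [0] assumes the first content block is text. Because content is a list, a slightly more defensive sketch joins every text block and skips the rest. The helper name extract_text is hypothetical, and the sample response is made up and trimmed to the fields used here:

```python
def extract_text(response):
    """Hypothetical helper: join all text blocks in a converse response."""
    blocks = response["output"]["message"]["content"]
    # Blocks without a "text" key are skipped.
    return "".join(block["text"] for block in blocks if "text" in block)


# Assumption: invented, trimmed-down response used only for illustration.
sample = {
    "output": {
        "message": {
            "role": "assistant",
            "content": [{"text": "1+1 "}, {"text": "is 2."}],
        }
    }
}

print(extract_text(sample))  # prints: 1+1 is 2.
```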

Understanding Message Types

There are two main message types you'll work with:

  • User messages - Content you want to feed into the model (role: "user")
  • Assistant messages - Content the model has produced (role: "assistant")

[Figure: A chat window labeling "Define quantum computing" as the user message and the AI reply as the assistant message.]

Both message types follow the same structure with a role and content list. This consistency makes it easy to build conversations by alternating between user and assistant messages.

Because the assistant message you get back from Bedrock differs from your user message only in its role and content, you can append it to your messages list as-is and send the whole list with the next request. That is how you chain requests into a longer conversation.
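
A minimal sketch of that chaining, assuming a hypothetical helper named send that receives the Bedrock Runtime Client, the model ID, and the running list of messages:

```python
def send(client, model_id, messages, text):
    """Hypothetical helper: add a user turn, call the model, record its reply."""
    messages.append({"role": "user", "content": [{"text": text}]})
    # Send the full history so the model sees the earlier turns.
    response = client.converse(modelId=model_id, messages=messages)
    reply = response["output"]["message"]
    # The reply already has a role and a content list, so store it unchanged.
    messages.append(reply)
    # Assumption: the first content block of the reply is text.
    return reply["content"][0]["text"]
```

Start with an empty list and pass the same list to each call. After two calls it holds four messages, alternating between user and assistant.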