The MCP (Model Context Protocol) client is the bridge between your server and MCP servers. Think of it as your access point to all the tools an MCP server provides. When your server needs one of those tools, the client handles the message passing and protocol details for you.

Transport Agnostic Communication

One of MCP's key strengths is that it is transport agnostic, a fancy way of saying the client and server exchange the same messages no matter which communication channel carries them. The most common setup runs both the MCP client and the MCP server on the same machine, where they communicate through standard input/output.

[Figure: our server holds the MCP client, which talks both ways over standard input/output with a GitHub MCP server running locally.]
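
To make the local setup concrete, here is a minimal sketch of one round trip over standard input/output. MCP messages are JSON-RPC 2.0, and over stdio each one is written as a single line. The tiny server here is a hypothetical stand-in that answers every request with an empty result.

```python
import json
import subprocess
import sys

# Hypothetical stand-in for an MCP server: reads one JSON message per line
# and answers each with an empty result.
SERVER_SOURCE = """
import json, sys
for line in sys.stdin:
    request = json.loads(line)
    reply = {"jsonrpc": "2.0", "id": request["id"], "result": {}}
    print(json.dumps(reply), flush=True)
"""

# The client launches the server as a child process on the same machine.
with subprocess.Popen(
    [sys.executable, "-c", SERVER_SOURCE],
    stdin=subprocess.PIPE,
    stdout=subprocess.PIPE,
    text=True,
) as server:
    # Client to server: write one line to the child's standard input.
    message = {
        "jsonrpc": "2.0",
        "id": 1,
        "method": "tools/list",
        "params": {
            "_meta": {
                "io.modelcontextprotocol/protocolVersion": "2026-07-28",
                "io.modelcontextprotocol/clientInfo": {"name": "ExampleClient", "version": "1.0.0"},
                "io.modelcontextprotocol/clientCapabilities": {},
            }
        },
    }
    server.stdin.write(json.dumps(message) + "\n")
    server.stdin.flush()

    # Server to client: read one line from the child's standard output.
    reply = json.loads(server.stdout.readline())

print(reply)  # {'jsonrpc': '2.0', 'id': 1, 'result': {}}
```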

But you're not limited to that approach. MCP clients and servers can also connect over:

  • HTTP
  • WebSockets
  • Various other network protocols

[Figure: our server contains the MCP client, which talks both ways with an MCP server for GitHub over WebSockets.]
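
One way to picture transport independence is as a small interface the client depends on. This is a sketch, not the API of any MCP SDK: Transport, handle, list_tools and both transport classes are hypothetical names, and a local socket pair stands in for a real network protocol such as WebSockets.

```python
import json
import socket
from typing import Protocol


class Transport(Protocol):
    """Hypothetical interface: deliver a message and return the reply."""

    def request(self, message: dict) -> dict: ...


def handle(message: dict) -> dict:
    """Hypothetical server logic: answer every request with an empty result."""
    return {"jsonrpc": "2.0", "id": message["id"], "result": {}}


class InProcessTransport:
    """Calls the server logic directly, with no serialization."""

    def request(self, message: dict) -> dict:
        return handle(message)


class SocketTransport:
    """Sends the message and the reply as JSON lines over a socket pair."""

    def request(self, message: dict) -> dict:
        client, server = socket.socketpair()
        with client, server:
            client.sendall(json.dumps(message).encode() + b"\n")
            with server.makefile("r") as incoming:
                received = json.loads(incoming.readline())
            server.sendall(json.dumps(handle(received)).encode() + b"\n")
            with client.makefile("r") as incoming:
                return json.loads(incoming.readline())


def list_tools(transport: Transport) -> dict:
    """Client code that never needs to know which transport it was given."""
    return transport.request({
        "jsonrpc": "2.0",
        "id": 1,
        "method": "tools/list",
        "params": {
            "_meta": {
                "io.modelcontextprotocol/protocolVersion": "2026-07-28",
                "io.modelcontextprotocol/clientInfo": {"name": "ExampleClient", "version": "1.0.0"},
                "io.modelcontextprotocol/clientCapabilities": {},
            }
        },
    })


print(list_tools(InProcessTransport()) == list_tools(SocketTransport()))  # True
```

The list_tools function is identical in both calls; only the object carrying the message changes.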

Message Types

Once connected, the client and server exchange message types defined in the MCP specification. You'll mostly work with two request/result pairs: one for listing tools and one for calling them.

[Figure: the MCP client in our server sends a ListToolsRequest to a GitHub MCP server, which replies with a ListToolsResult.]

ListToolsRequest/ListToolsResult: The client asks the server "what tools do you provide?" and gets back a list of the available tools, along with the arguments each one accepts.
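
On the wire, a ListToolsRequest uses the JSON-RPC method "tools/list". This sketch shows roughly what the pair looks like; the list_repositories tool and its per_page argument are made up for illustration and are not taken from a real GitHub MCP server.

```python
# ListToolsRequest: "what tools do you provide?"
list_tools_request = {
    "jsonrpc": "2.0",
    "id": 1,
    "method": "tools/list",
    "params": {
        "_meta": {
            "io.modelcontextprotocol/protocolVersion": "2026-07-28",
            "io.modelcontextprotocol/clientInfo": {"name": "ExampleClient", "version": "1.0.0"},
            "io.modelcontextprotocol/clientCapabilities": {},
        }
    },
}

# ListToolsResult: the reply reuses the request's id.
list_tools_response = {
    "jsonrpc": "2.0",
    "id": 1,
    "result": {
        "resultType": "complete",
        "tools": [
            {
                "name": "list_repositories",  # hypothetical tool
                "description": "List the user's GitHub repositories",
                # JSON Schema describing the arguments the tool accepts
                "inputSchema": {
                    "type": "object",
                    "properties": {"per_page": {"type": "integer"}},
                },
            }
        ],
    },
}

tool_names = [tool["name"] for tool in list_tools_response["result"]["tools"]]
print(tool_names)  # ['list_repositories']
```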

[Figure: our server holds the MCP client, which sends a CallToolRequest to an MCP server for GitHub and gets back a CallToolResult.]

CallToolRequest/CallToolResult: The client tells the server "run this specific tool with these arguments" and receives the execution results.
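
A CallToolRequest uses the JSON-RPC method "tools/call". As a rough sketch of the pair, assuming a hypothetical list_repositories tool and placeholder repository names:

```python
# CallToolRequest: "run this specific tool with these arguments"
call_tool_request = {
    "jsonrpc": "2.0",
    "id": 2,
    "method": "tools/call",
    "params": {
        "name": "list_repositories",  # hypothetical tool
        "arguments": {"per_page": 10},  # hypothetical argument
    },
}

# CallToolResult: a list of content blocks plus an error flag.
call_tool_response = {
    "jsonrpc": "2.0",
    "id": 2,
    "result": {
        # Placeholder repository names
        "content": [{"type": "text", "text": "example-user/notes, example-user/site"}],
        "isError": False,
    },
}

result = call_tool_response["result"]
output = "".join(b["text"] for b in result["content"] if b["type"] == "text")
print(output)  # example-user/notes, example-user/site
```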

Complete Flow Example

Here's how all the pieces work together. Let's say a user asks "What repositories do I have?" and follow that question through the complete communication flow.

[Figure: sequence diagram with the user, our server, MCP client, MCP server, GitHub and Claude; the user's question goes to our server.]

The process starts when a user submits their question to your server. But before your server can ask Claude for help, it needs to know what tools are available.

[Figure: sequence diagram; our server tells the MCP client it needs tools for Claude, followed by ListToolsRequest and ListToolsResult.]

Your server asks the MCP client for a list of tools. The client sends a ListToolsRequest to the MCP server and gets back a ListToolsResult with all available tools.
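
From your server's point of view this step is a single method call; the client builds the request and unwraps the reply. A minimal sketch, where McpClient, fake_server and the list_repositories tool are hypothetical names rather than an SDK's API, and the session's initialization handshake is skipped:

```python
import itertools
from typing import Callable


class McpClient:
    """Hypothetical client: hides the JSON-RPC details from your server."""

    def __init__(self, send: Callable[[dict], dict]):
        self._send = send  # any transport that returns the reply
        self._ids = itertools.count(1)  # a fresh id for every request

    def list_tools(self) -> list:
        request_id = next(self._ids)
        reply = self._send({"jsonrpc": "2.0", "id": request_id, "method": "tools/list"})
        if reply["id"] != request_id:
            raise RuntimeError("reply does not match the request")
        return reply["result"]["tools"]


def fake_server(message: dict) -> dict:
    """Hypothetical MCP server that offers one made-up tool."""
    tool = {"name": "list_repositories", "inputSchema": {"type": "object"}}
    return {"jsonrpc": "2.0", "id": message["id"], "result": {"tools": [tool]}}


tools = McpClient(fake_server).list_tools()
print(tools[0]["name"])  # list_repositories
```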

[Figure: sequence diagram of the tool list exchange, adding an arrow labeled "Query + Tools" from our server to Claude.]

Now your server has everything needed to make the initial request to Claude: the user's question plus the list of available tools.
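
The "Query + Tools" request can be sketched as a plain request body for Claude's Messages API. MCP names the argument schema inputSchema while the Messages API calls it input_schema, so each tool is renamed on the way through. The model name, token limit, helper function and tool are placeholders.

```python
def to_claude_tool(mcp_tool: dict) -> dict:
    """Hypothetical helper: map an MCP tool definition to Claude's tool format."""
    return {
        "name": mcp_tool["name"],
        "description": mcp_tool.get("description", ""),
        "input_schema": mcp_tool["inputSchema"],
    }


# Made-up tool, standing in for the contents of a ListToolsResult.
mcp_tools = [
    {
        "name": "list_repositories",
        "description": "List the user's GitHub repositories",
        "inputSchema": {"type": "object", "properties": {}},
    }
]

request_body = {
    "model": "your-model-name",  # placeholder
    "max_tokens": 1024,  # arbitrary limit
    "messages": [{"role": "user", "content": "What repositories do I have?"}],
    "tools": [to_claude_tool(tool) for tool in mcp_tools],
}
```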

[Figure: sequence diagram; after the tool list exchange, our server sends "Query + Tools" to Claude, which replies "ToolUse".]

Claude compares the question with the available tools and decides it needs to call one to answer. Instead of a final answer, it responds with a tool use request naming the tool and its arguments.
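
Your server can spot such a response by its stop reason and its tool_use content blocks. This sketch uses a trimmed, hand-written response; the id, tool name, arguments and the find_tool_uses helper are all illustrative assumptions.

```python
# Hand-written example of a response asking for a tool (values are made up).
claude_response = {
    "stop_reason": "tool_use",
    "content": [
        {"type": "text", "text": "Let me look that up."},
        {
            "type": "tool_use",
            "id": "toolu_example",
            "name": "list_repositories",
            "input": {"per_page": 10},
        },
    ],
}


def find_tool_uses(response: dict) -> list:
    """Hypothetical helper: return the tool_use blocks, or [] for a final answer."""
    if response["stop_reason"] != "tool_use":
        return []
    return [block for block in response["content"] if block["type"] == "tool_use"]


tool_uses = find_tool_uses(claude_response)
print([block["name"] for block in tool_uses])  # ['list_repositories']
```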

[Figure: sequence diagram of the flow so far, adding our server telling the MCP client "Please run this tool with these args".]

Your server recognizes that Claude wants to run a tool, but with MCP it doesn't execute tools itself; that's the MCP server's job. So it asks the MCP client to run the tool with the arguments Claude specified.
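
The handoff is mostly a matter of forwarding two fields: the tool name, and Claude's "input" as the tool's arguments. A small sketch, with delegate, RecordingClient and the tool itself as hypothetical names:

```python
class RecordingClient:
    """Hypothetical MCP client that records what it was asked to run."""

    def __init__(self):
        self.calls = []

    def call_tool(self, name: str, arguments: dict) -> dict:
        self.calls.append((name, arguments))
        return {"content": [], "isError": False}


def delegate(client, tool_use: dict) -> dict:
    """Hypothetical helper: no tool logic here, just forward Claude's request."""
    return client.call_tool(tool_use["name"], tool_use["input"])


# Made-up tool_use block from Claude.
tool_use = {
    "type": "tool_use",
    "id": "toolu_example",
    "name": "list_repositories",
    "input": {"per_page": 10},
}

client = RecordingClient()
delegate(client, tool_use)
print(client.calls)  # [('list_repositories', {'per_page': 10})]
```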

[Figure: sequence diagram adding a CallToolRequest from the MCP client to the MCP server, then the MCP server's request to GitHub.]

The MCP client sends a CallToolRequest to the MCP server, which then makes the actual request to GitHub to fetch the user's repositories.
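
On the MCP server's side, this step turns a tool call into an ordinary HTTP request. The sketch assumes the server uses GitHub's REST endpoint GET /user/repos; the tool name, the build_github_request helper and the token are placeholders, and a real GitHub MCP server may work differently. The request is built but not sent.

```python
from urllib.parse import urlencode
from urllib.request import Request


def build_github_request(params: dict, token: str) -> Request:
    """Hypothetical handler: map CallToolRequest params to a GitHub API request."""
    if params["name"] != "list_repositories":  # made-up tool name
        raise ValueError(f"unknown tool: {params['name']}")

    # Assumption: the tool's arguments map directly to query parameters.
    url = "https://api.github.com/user/repos"
    query = urlencode(params.get("arguments", {}))
    if query:
        url = f"{url}?{query}"

    return Request(url, headers={"Authorization": f"Bearer {token}"})


params = {"name": "list_repositories", "arguments": {"per_page": 10}}
github_request = build_github_request(params, token="placeholder-token")
print(github_request.full_url)  # https://api.github.com/user/repos?per_page=10
```

In this design the GitHub URL and credentials live in the MCP server, so neither your server nor Claude has to know them.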

[Figure: sequence diagram of messages among the user, our server, MCP client, MCP server, Claude and GitHub, up to the tool result.]

GitHub responds with the repository data, which the MCP server wraps in a CallToolResult and sends back to the MCP client.
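
The wrapping step might look like the following sketch. The wrap_github_response helper, the sample data and the choice to keep only each repository's full_name are assumptions; a real server decides for itself how much of GitHub's response to pass along.

```python
import json


def wrap_github_response(status: int, body: str) -> dict:
    """Hypothetical helper: turn GitHub's HTTP reply into a CallToolResult."""
    if status != 200:
        # Report the failure inside the result so it can be shown to Claude.
        text = f"GitHub returned status {status}"
        return {"content": [{"type": "text", "text": text}], "isError": True}

    # Assumption: only the repository names are needed.
    names = [repo["full_name"] for repo in json.loads(body)]
    return {"content": [{"type": "text", "text": ", ".join(names)}], "isError": False}


# Placeholder data, trimmed to a single field per repository.
body = json.dumps([{"full_name": "example-user/notes"}, {"full_name": "example-user/site"}])
result = wrap_github_response(200, body)
print(result["content"][0]["text"])  # example-user/notes, example-user/site
```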

[Figure: sequence diagram of the full flow from the user to GitHub, adding a toolResult message from our server to Claude.]

The MCP client passes the tool result back to your server, which then sends it to Claude as part of a follow-up message.
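
The follow-up carries the whole conversation so far: the original question, Claude's tool use request, and a tool_result block that points back to that request by id. A minimal sketch, assuming text-only tool output; the to_tool_result helper and all values are placeholders.

```python
def to_tool_result(tool_use_id: str, mcp_result: dict) -> dict:
    """Hypothetical helper: map a CallToolResult to Claude's tool_result block."""
    return {
        "type": "tool_result",
        "tool_use_id": tool_use_id,  # ties the result to Claude's request
        # Assumption: only text blocks are forwarded.
        "content": [
            {"type": "text", "text": block["text"]}
            for block in mcp_result["content"]
            if block["type"] == "text"
        ],
        "is_error": mcp_result.get("isError", False),
    }


# Made-up values for the request Claude made and the result that came back.
tool_use = {"type": "tool_use", "id": "toolu_example", "name": "list_repositories", "input": {}}
mcp_result = {"content": [{"type": "text", "text": "example-user/notes"}], "isError": False}

messages = [
    {"role": "user", "content": "What repositories do I have?"},
    {"role": "assistant", "content": [tool_use]},
    {"role": "user", "content": [to_tool_result(tool_use["id"], mcp_result)]},
]
```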

[Figure: sequence diagram of the whole flow between the user, our server, MCP client, MCP server, Claude and GitHub.]

Finally, Claude has all the information it needs and writes a response like "Your repositories are...", which your server sends back to the user.
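
Seen from your server, the whole flow reduces to a short loop. This is a sketch under heavy assumptions: fake_claude and FakeMcpClient are hypothetical stand-ins that return canned data in place of real API and MCP calls, and the tool and repository names are made up.

```python
class FakeMcpClient:
    """Hypothetical stand-in for the MCP client, MCP server and GitHub."""

    def list_tools(self) -> list:
        return [{"name": "list_repositories", "inputSchema": {"type": "object"}}]

    def call_tool(self, name: str, arguments: dict) -> dict:
        return {"content": [{"type": "text", "text": "example-user/notes"}], "isError": False}


def fake_claude(messages: list, tools: list) -> dict:
    """Hypothetical stand-in for Claude: asks for a tool once, then answers."""
    last = messages[-1]["content"]
    if isinstance(last, str):  # the user's question, no tool result yet
        block = {"type": "tool_use", "id": "toolu_example", "name": tools[0]["name"], "input": {}}
        return {"stop_reason": "tool_use", "content": [block]}
    repos = last[0]["content"][0]["text"]
    text = f"Your repositories are: {repos}"
    return {"stop_reason": "end_turn", "content": [{"type": "text", "text": text}]}


def answer(question: str, client, claude) -> str:
    # Ask the MCP client which tools exist and convert them to Claude's format.
    tools = [
        {"name": tool["name"], "input_schema": tool["inputSchema"]}
        for tool in client.list_tools()
    ]
    messages = [{"role": "user", "content": question}]

    while True:
        response = claude(messages, tools)
        if response["stop_reason"] != "tool_use":
            # No more tools needed: return Claude's text to the user.
            return "".join(b["text"] for b in response["content"] if b["type"] == "text")

        # Run each requested tool through the MCP client.
        results = []
        for block in response["content"]:
            if block["type"] == "tool_use":
                result = client.call_tool(block["name"], block["input"])
                results.append({
                    "type": "tool_result",
                    "tool_use_id": block["id"],
                    "content": result["content"],
                })

        # Send the results back to Claude in a follow-up message.
        messages.append({"role": "assistant", "content": response["content"]})
        messages.append({"role": "user", "content": results})


reply = answer("What repositories do I have?", FakeMcpClient(), fake_claude)
print(reply)  # Your repositories are: example-user/notes
```

It is a loop rather than a fixed sequence because Claude may ask for another tool after seeing the first result.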

Yes, this flow involves many steps, but each component has a clear responsibility. The MCP client hides the details of talking to MCP servers, so you can focus on your application logic while still using external tools and services such as GitHub.