Now that we've built our MCP server, let's recap the three core server primitives and understand when to use each one. The key insight is that each primitive is controlled by a different part of your application stack.

[Figure: Tools, resources, and prompts compared. Claude controls tools, our app controls resources, and the user controls prompts.]

Tools: Model-Controlled

Tools are controlled by Claude. The model decides when to call these functions, and it uses their results directly to accomplish the task at hand.

Use tools when you want to give Claude additional capabilities. For example, if you ask Claude to calculate the square root of 3 using JavaScript and a JavaScript execution tool is available, Claude decides on its own to call that tool and answers with the result.

The decision to use the tool was 100% model-controlled - Claude recognized it needed to execute code and chose the appropriate tool without any prompting from the application or user.
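
Here's a minimal sketch of that control flow. It doesn't use an MCP SDK or call Claude: fake_model is a hypothetical stand-in for the model, a hypothetical square_root tool replaces the JavaScript execution tool, and the reply format is simplified for illustration.

```python
import math


def square_root(value: float) -> float:
    """Hypothetical tool exposed by the server."""
    return math.sqrt(value)


# Tool name -> implementation (illustrative registry, not an SDK API).
TOOLS = {"square_root": square_root}


def fake_model(message: str, tool_names: list, tool_result=None) -> dict:
    """Hypothetical stand-in for Claude; the choice to call a tool is made here."""
    if tool_result is not None:
        # The model uses the tool's result to write its final answer.
        return {"type": "text", "text": f"The answer is {tool_result:.4f}."}
    if "square root of" in message and "square_root" in tool_names:
        number = float(message.rsplit(" ", 1)[-1])  # Assumes the number comes last.
        return {"type": "tool_call", "name": "square_root",
                "arguments": {"value": number}}
    return {"type": "text", "text": "No tool needed."}


def handle_message(message: str) -> str:
    """App code: advertises the tools and runs whichever one the model requests."""
    reply = fake_model(message, list(TOOLS))
    if reply["type"] == "tool_call":
        result = TOOLS[reply["name"]](**reply["arguments"])
        reply = fake_model(message, list(TOOLS), tool_result=result)
    return reply["text"]


print(handle_message("Calculate the square root of 3"))  # The answer is 1.7321.
```

Notice that handle_message never names a specific tool. The app only relays the call the model asked for and hands the result back.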

Resources: App-Controlled

Resources are controlled by your application code. Your app decides when to fetch resource data and how to use it, typically for UI purposes or to add context to conversations.

Use resources when you need to get data into your app. Common examples include:

  • Populating autocomplete options in your UI
  • Fetching documents to display in a file picker
  • Adding context to messages before sending them to Claude

The "Add from Google Drive" feature in Claude's web interface follows this pattern. The application fetches the list of available documents and displays it in the UI, then injects the selected document's content into the chat context.
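
This list-then-inject pattern can be sketched roughly as follows. It is not how the Google Drive feature is actually implemented: the docs:// URIs, the document contents, the helper functions, and the document tag format are all hypothetical, and an in-memory dictionary stands in for the MCP server.

```python
# Hypothetical resources: URI -> content (stands in for the MCP server).
RESOURCES = {
    "docs://report.md": "Notes from the planning meeting.",
    "docs://roadmap.md": "Draft of the product roadmap.",
}


def list_resources() -> list:
    """Return the available URIs, e.g. to fill a file picker."""
    return sorted(RESOURCES)


def read_resource(uri: str) -> str:
    """Return the content of one resource."""
    return RESOURCES[uri]


def autocomplete(prefix: str) -> list:
    """UI use: keep the URIs whose name (after the scheme) starts with prefix."""
    return [uri for uri in list_resources()
            if uri.split("://", 1)[1].startswith(prefix)]


def build_message(question: str, uri: str) -> str:
    """Context use: prepend the selected document (tag format is an assumption)."""
    content = read_resource(uri)
    return f'<document uri="{uri}">\n{content}\n</document>\n\n{question}'


print(autocomplete("re"))  # ['docs://report.md']
print(build_message("What was decided?", "docs://report.md"))
```

Every read here is triggered by application code. Claude only sees the finished message, with the document already included.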

Prompts: User-Controlled

Prompts are controlled by users. A prompt is a predefined workflow, and the user decides when to trigger it through a direct action such as clicking a button, selecting a menu option, or typing a slash command.

Use prompts when you want to offer predefined workflows that users can start on demand. In Claude's interface, for example, the workflow buttons below the chat input let users quickly start common tasks like writing, learning, or coding.
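
Here's a minimal sketch of the slash-command case. The summarize and explain prompts, the doc_id argument, and both helper functions are hypothetical, and the message format is a simplified role/content pair rather than the exact MCP schema.

```python
# Hypothetical prompt templates that a server might offer.
PROMPTS = {
    "summarize": "Summarize the document {doc_id} in three bullet points.",
    "explain": "Explain the document {doc_id} to a beginner.",
}


def get_prompt(name: str, arguments: dict) -> list:
    """Fill in a template and return it as a list of messages (simplified shape)."""
    return [{"role": "user", "content": PROMPTS[name].format(**arguments)}]


def handle_input(text: str) -> list:
    """Expand a prompt only when the user explicitly types a slash command."""
    if text.startswith("/"):
        # Assumes the form "/<prompt name> <doc_id>".
        name, _, doc_id = text[1:].partition(" ")
        return get_prompt(name, {"doc_id": doc_id})
    # Ordinary input passes through unchanged.
    return [{"role": "user", "content": text}]


print(handle_input("/summarize report.md")[0]["content"])
# Summarize the document report.md in three bullet points.
```

A button or menu item would call get_prompt the same way. In each case, nothing runs until the user asks for it.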

Choosing the Right Primitive

When building your MCP server, think about who needs to control each piece of functionality:

  • Need to extend Claude's capabilities? Use tools
  • Need to get data into your app's UI? Use resources
  • Need to offer users predefined workflows? Use prompts

These are high-level guidelines, so weigh them against your specific use case. Each primitive serves a different part of the application stack: tools serve the model, resources serve the app, and prompts serve the users.
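
One way to see the split is at the protocol level. MCP messages use JSON-RPC 2.0, and each primitive has its own request method: tools/call, resources/read, and prompts/get. The sketch below maps each controller to its method; the build_request helper and the tool name, URI, prompt name, and arguments are hypothetical.

```python
import json

# Who makes the decision -> the MCP method the client sends as a result.
METHOD_BY_CONTROLLER = {
    "model": "tools/call",
    "app": "resources/read",
    "user": "prompts/get",
}


def build_request(controller: str, params: dict, request_id: int) -> dict:
    """Hypothetical helper: wrap params in a JSON-RPC 2.0 request."""
    return {
        "jsonrpc": "2.0",
        "id": request_id,
        "method": METHOD_BY_CONTROLLER[controller],
        "params": params,
    }


# The names, URI, and arguments below are made up for illustration.
requests = [
    build_request("model", {"name": "run_javascript",
                            "arguments": {"code": "Math.sqrt(3)"}}, 1),
    build_request("app", {"uri": "docs://report.md"}, 2),
    build_request("user", {"name": "summarize",
                           "arguments": {"doc_id": "report.md"}}, 3),
]

for request in requests:
    print(json.dumps(request))
```

The MCP client in your app sends all three requests. What differs is whose decision triggers each one.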