When you build a prompt evaluation workflow, graders provide measurable signals about output quality. A grader takes model output and returns feedback you can track, typically a number from 1 to 10, where 10 represents high quality and 1 represents poor quality.

Types of Graders

[Figure: Code, model, and human graders, each with its uses; model and human graders can also compare two versions.]

There are three main approaches to grading model outputs:

  • Code graders - Programmatically evaluate outputs using custom logic
  • Model graders - Use another AI model to assess quality
  • Human graders - Have people manually review and score outputs

Code Graders

Code graders let you implement any programmatic check you can imagine. Common uses include:

  • Checking output length
  • Verifying that the output includes or avoids certain words
  • Validating JSON, Python, or regex syntax
  • Computing readability scores

The only requirement is that your code returns some measurable signal when it runs.
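
As a minimal sketch, a code grader could combine a length check with required and banned words. The function name grade_length_and_words, its parameters, the 50-word default, and the linear mapping of passed checks onto the 1 to 10 scale are all assumptions made for illustration.

```python
import re


# Hypothetical helper: the name, parameters, and scoring rule are assumptions.
def grade_length_and_words(output, max_words=50, required=(), banned=()):
    # Lowercase and split into whole words so "cat" does not match "category"
    words = re.findall(r"\w+", output.lower())
    vocabulary = set(words)

    checks = [len(words) <= max_words]
    checks += [word.lower() in vocabulary for word in required]
    checks += [word.lower() not in vocabulary for word in banned]

    # Map the fraction of passed checks onto the 1 to 10 scale
    return 1 + 9 * sum(checks) / len(checks)


# Passes the length and required-word checks, fails the banned-word check
print(grade_length_and_words(
    "Here is the regex you asked for",
    max_words=10,
    required=["regex"],
    banned=["here"],
))  # prints 7.0
```

Because no model is involved, the same output always receives the same score.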

Model Graders

Model graders make an additional API request to evaluate the original output. Because the criteria are written in natural language, this approach can assess qualities that are hard to check in code, such as:

  • Response quality
  • Quality of instruction following
  • Completeness
  • Helpfulness
  • Safety
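
A model grader can also compare two versions on one of these criteria instead of scoring a single output. One possible shape is sketched here; compare_by_model, the prompt wording, and the ask_model callable (a stand-in for your API request) are hypothetical.

```python
# Hypothetical helper: ask_model is assumed to take a prompt and return text.
def compare_by_model(task, output_a, output_b, criterion, ask_model):
    prompt = (
        f"Task: {task}\n\n"
        f"Response A:\n{output_a}\n\n"
        f"Response B:\n{output_b}\n\n"
        f"Which response is better on {criterion}? Reply with only A or B."
    )
    # Normalize whitespace and case before checking the verdict
    verdict = ask_model(prompt).strip().upper()
    if verdict not in {"A", "B"}:
        raise ValueError(f"Unexpected verdict: {verdict!r}")
    return verdict


# A canned reply stands in for a real model call
winner = compare_by_model(
    "Write a regex that matches a digit",
    "[a-z]",
    r"\d",
    "instruction following",
    ask_model=lambda prompt: " b\n",
)
print(winner)  # prints B
```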

Human Graders

Human graders provide the most flexibility but are time-intensive and tedious. They're useful for evaluating:

  • General response quality
  • Comprehensiveness
  • Depth
  • Conciseness
  • Relevance
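
To make manual review less tedious, you might hand reviewers a score sheet with one column per criterion and read their scores back afterward. The CSV layout, the column names, and both function names in this sketch are assumptions.

```python
import csv
import io
from statistics import mean

# Assumed column names, one per criterion
CRITERIA = ["quality", "comprehensiveness", "depth", "conciseness", "relevance"]


# Hypothetical helper: builds a CSV sheet with blank score cells
def make_review_sheet(outputs):
    buffer = io.StringIO()
    writer = csv.writer(buffer)
    writer.writerow(["output", *CRITERIA])
    for output in outputs:
        writer.writerow([output] + [""] * len(CRITERIA))
    return buffer.getvalue()


# Hypothetical helper: averages each row of a fully filled-in sheet
def read_scores(sheet):
    rows = csv.DictReader(io.StringIO(sheet))
    return [mean(float(row[name]) for name in CRITERIA) for row in rows]


# Made-up reviewer scores for a single output
filled = "output," + ",".join(CRITERIA) + "\nprint(1),8,7,6,9,10\n"
print(read_scores(filled))  # prints [8.0]
```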

Defining Evaluation Criteria

[Figure: How will we know if our prompt is producing good outputs? Three criteria: format, valid syntax, and task following.]

Before implementing any grader, you need clear evaluation criteria. For a code generation prompt, you might focus on:

  • Format - Should return only Python, JSON, or Regex without explanation
  • Valid Syntax - Produced code should have valid syntax
  • Task Following - Response should directly address the user's task with accurate code

[Figure: Format and valid syntax grouped under a code grader; task following grouped under a model grader.]

The first two criteria work well with code graders because they can be checked mechanically. Task following is better suited to a model grader, since it requires judging whether the code does what the user asked.
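
A rough sketch of the syntax check hands the output to Python's standard library parser for each format. The name grade_syntax is an assumption. Output that parses scores 10, and output that fails to parse scores 0.

```python
import ast
import json
import re

# Format labels mapped to standard library parsers
PARSERS = {"python": ast.parse, "json": json.loads, "regex": re.compile}


# Hypothetical helper: returns 10 if the output parses, 0 otherwise
def grade_syntax(output, fmt):
    try:
        PARSERS[fmt](output.strip())
    except (SyntaxError, ValueError, re.error):
        # json.JSONDecodeError is a subclass of ValueError
        return 0
    return 10


print(grade_syntax('{"a": 1}', "json"))                    # prints 10
print(grade_syntax('Here is the JSON: {"a": 1}', "json"))  # prints 0
print(grade_syntax("def f(:", "python"))                   # prints 0
print(grade_syntax("[a-z", "regex"))                       # prints 0
```

For JSON and Python, surrounding explanation usually breaks parsing, so this check covers much of the format criterion too. Regex is the exception: plain prose such as "Here is your pattern" compiles as a valid regex, so it would need a separate format check.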

Implementing a Model Grader

Here's how to build a model grader function. It assumes the helpers add_user_message, add_assistant_message, and chat are already defined:

python
import json

def grade_by_model(test_case, output):
    # Build the evaluation prompt from the task and the generated solution
    eval_prompt = f"""
    You are an expert code reviewer. Evaluate this AI-generated solution.
    
    Task: {test_case["task"]}
    Solution: {output}
    
    Provide your evaluation as a structured JSON object with:
    - "strengths": An array of 1-3 key strengths
    - "weaknesses": An array of 1-3 key areas for improvement  
    - "reasoning": A concise explanation of your assessment
    - "score": A number between 1-10
    """
    
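    messages = []
    add_user_message(messages, eval_prompt)
    # Prefill an opening JSON code fence and stop at the closing fence,
    # so the reply contains only the JSON object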
    add_assistant_message(messages, "```json")

    eval_text = chat(messages, stop_sequences=["```"])
    return json.loads(eval_text)

The key insight is to ask for strengths, weaknesses, and reasoning alongside the score, so the model has to justify the number it gives. When asked for a score alone, models tend to default to middling values around 6.
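
The grader's reply is model-generated text, so it may be worth confirming that all four fields are present and the score is in range before relying on it. This sketch assumes a hypothetical parse_grade helper that could replace the bare json.loads call; the sample reply is made up.

```python
import json

REQUIRED_KEYS = ("strengths", "weaknesses", "reasoning", "score")


# Hypothetical helper: parses the reply and rejects incomplete grades
def parse_grade(eval_text):
    # json.loads ignores whitespace before and after the object
    grade = json.loads(eval_text)

    missing = [key for key in REQUIRED_KEYS if key not in grade]
    if missing:
        raise ValueError(f"Missing keys: {missing}")

    score = grade["score"]
    # bool is a subclass of int, so exclude it explicitly
    is_number = isinstance(score, (int, float)) and not isinstance(score, bool)
    if not is_number or not 1 <= score <= 10:
        raise ValueError(f"Invalid score: {score!r}")
    return grade


# Made-up grader reply
reply = """
{"strengths": ["Concise"], "weaknesses": ["No error handling"],
 "reasoning": "Correct but fragile.", "score": 7}
"""
print(parse_grade(reply)["score"])  # prints 7
```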

Integrating the Grader

Update your test case function to call the model grader on each output. The run_prompt function is assumed to be defined already:

python
def run_test_case(test_case):
    output = run_prompt(test_case)

    # Get model evaluation
    model_grade = grade_by_model(test_case, output)
    score = model_grade["score"]
    reasoning = model_grade["reasoning"]

    return {
        "output": output,
        "test_case": test_case,
        "score": score,
        "reasoning": reasoning
    }
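
Keeping the reasoning next to each score makes low scores easier to diagnose. As one possible use, assuming a list of dictionaries shaped like the return value above, a hypothetical weakest_cases helper could surface the worst results first; the sample data is made up.

```python
# Hypothetical helper: returns (score, task, reasoning) for the lowest scores
def weakest_cases(results, count=2):
    ranked = sorted(results, key=lambda result: result["score"])
    return [
        (result["score"], result["test_case"]["task"], result["reasoning"])
        for result in ranked[:count]
    ]


# Made-up results; the "output" field is omitted for brevity
sample_results = [
    {"test_case": {"task": "Parse a date"}, "score": 9, "reasoning": "Correct"},
    {"test_case": {"task": "Match an email"}, "score": 4, "reasoning": "Misses subdomains"},
    {"test_case": {"task": "Emit JSON"}, "score": 6, "reasoning": "Adds extra prose"},
]

for score, task, reasoning in weakest_cases(sample_results):
    print(f"{score}: {task} ({reasoning})")
```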

Calculating Average Scores

To get an overall performance metric, calculate the average score across all test cases:

python
from statistics import mean

def run_eval(dataset):
    results = []

    for test_case in dataset:
        result = run_test_case(test_case)
        results.append(result)

    # mean() raises StatisticsError if the dataset is empty
    average_score = mean([result["score"] for result in results])
    print(f"Average score: {average_score}")

    return results

The average gives you a single, concrete metric for tracking prompt performance over time. Model graders can be somewhat inconsistent, scoring the same output differently from one run to the next, but they provide a starting point for measuring and improving your prompts systematically.
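
One way to gauge that inconsistency is to grade the same output several times and look at the spread. In this sketch, repeated_score, the grade_once callable (a stand-in for one model grading call), and the default of three runs are assumptions.

```python
from statistics import mean, stdev


# Hypothetical helper: grade_once is assumed to return one numeric score
def repeated_score(grade_once, runs=3):
    scores = [grade_once() for _ in range(runs)]
    # stdev is the sample standard deviation and needs at least two runs
    return mean(scores), stdev(scores)


# Made-up scores stand in for three model calls on the same output
canned_scores = iter([7.0, 8.0, 9.0])
average, spread = repeated_score(lambda: next(canned_scores))
print(average, spread)  # prints 8.0 1.0
```

If the gap between two prompt versions is small relative to this spread, it may reflect grader noise rather than a real improvement.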