The code we've written so far simulates a very simple exchange with Claude. But what happens when you want to continue a conversation? When you ask a follow-up question like "And 3 more?" after asking "What's 1+1?", you might expect Claude to understand you're asking about adding 3 to the previous result of 2.

[Figure: Chat app where the AI replies "The answer is 2." and then answers a follow-up question with "Adding 3 to 2 would result in 5."]

However, that doesn't happen automatically, because of how the Bedrock API and Claude handle messages.

No Message Storage

Bedrock and Claude do not store any messages. None of the messages you send get stored, and none of the responses you receive are stored either. Each API call is completely independent.

To have a conversation with multiple messages that maintain context, you need to:

  • Manually maintain a list of all messages in your code
  • Provide that entire list of messages with each follow-up request
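
These two steps can be sketched without calling AWS at all. In this minimal example, send is a hypothetical stand-in for a Bedrock request that only reports how many messages it was given, and the third question is made up for illustration.

```python
def send(messages):
    """Hypothetical stand-in for a Bedrock call: it sees only its argument."""
    return f"I received {len(messages)} message(s)."


history = []  # Step 1: the message list lives in your code
replies = []

# "And 2 more?" is an illustrative extra question
for question in ["What's 1+1?", "And 3 more?", "And 2 more?"]:
    history.append({"role": "user", "content": [{"text": question}]})
    reply = send(history)  # Step 2: send the entire list every time
    history.append({"role": "assistant", "content": [{"text": reply}]})
    replies.append(reply)
    print(reply)

# I received 1 message(s).
# I received 3 message(s).
# I received 5 message(s).
```

Each turn adds one user message and one assistant message, so every request is two messages longer than the one before it.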

Why Context Matters

Let's see what happens without proper context. If you send just "And 3 more?" as a standalone message, Claude has no idea what you're referring to. It will do its best to respond, but the answer won't make sense because it lacks the context of your previous conversation.

[Figure: A request with only the user message "And 3 more?" goes to AWS, which replies with an assistant message of six question marks.]

When you send only the follow-up question, Claude sees just that isolated message and tries to respond without knowing about the previous "What's 1+1?" exchange.

[Figure: A request to AWS with one user message, "What's 1 + 1?", and the assistant reply "1 + 1 is 2." coming back.]
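
A rough way to see the problem is to simulate it. In this sketch, toy_reply is a hypothetical pattern-matching function (not how Claude works) that shares one property with the API: it can use only the messages passed to it in that call.

```python
import re


def toy_reply(messages):
    """Hypothetical stateless responder: it knows only what is in `messages`."""
    last = messages[-1]["content"][0]["text"]

    addition = re.fullmatch(r"What's (\d+) \+ (\d+)\?", last)
    if addition:
        a, b = map(int, addition.groups())
        return f"{a} + {b} is {a + b}."

    follow_up = re.fullmatch(r"And (\d+) more\?", last)
    earlier = [m for m in messages if m["role"] == "assistant"]
    if follow_up and earlier:
        # Use the last number in the most recent assistant reply as the prior result
        numbers = re.findall(r"\d+", earlier[-1]["content"][0]["text"])
        previous = int(numbers[-1])
        n = int(follow_up.group(1))
        return f"{n} + {previous} is {n + previous}."

    # No earlier answer in this request, so there is nothing to add to
    return "??????"


# Two separate requests, each containing a single user message
first = toy_reply([{"role": "user", "content": [{"text": "What's 1 + 1?"}]}])
second = toy_reply([{"role": "user", "content": [{"text": "And 3 more?"}]}])

print(first)   # 1 + 1 is 2.
print(second)  # ??????
```

The second call fails even though it runs right after the first, because the result of 2 was never part of its input.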

Building Conversation Context

To maintain context, you need to include the full conversation history in each request. Here's how it works:

[Figure: Messages sent to AWS: user "What's 1 + 1?", assistant "1 + 1 is 2.", and user "And 3 more?". The reply is "3 + 2 is 5".]

Your message list should contain every previous exchange, including both user messages and assistant responses, followed by the new question. With this complete context, Claude can tell that "And 3 more?" means adding 3 to the previous result of 2.
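
Written out by hand, the list for the follow-up request might look like the sketch below. It uses the role and content structure from this lesson; the loop that prints a transcript is only there for illustration.

```python
# The full history sent with the follow-up request
messages = [
    {"role": "user", "content": [{"text": "What's 1 + 1?"}]},
    {"role": "assistant", "content": [{"text": "1 + 1 is 2."}]},
    {"role": "user", "content": [{"text": "And 3 more?"}]},
]

# Illustrative only: show what the model gets to read in this one request
transcript = [f"{m['role']}: {m['content'][0]['text']}" for m in messages]
print("\n".join(transcript))

# user: What's 1 + 1?
# assistant: 1 + 1 is 2.
# user: And 3 more?
```

The assistant message in the middle is text your code saved from the first response and is now sending back.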

Helper Functions for Message Management

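To make conversation management easier, you can create helper functions. The setup lines at the top are an assumption: they rely on your AWS credentials and region already being configured, and BEDROCK_MODEL_ID is a hypothetical environment variable name. If you already have client and model_id defined, keep your own.

python
import os

import boto3

# Assumption: AWS credentials and a default region are already configured
client = boto3.client("bedrock-runtime")
# Hypothetical environment variable holding the ID of the Claude model to call
model_id = os.environ["BEDROCK_MODEL_ID"]

def add_user_message(messages, text):
    """Append a user turn to the list in place."""
    user_message = {
        "role": "user",
        "content": [
            {"text": text}
        ]
    }
    messages.append(user_message)

def add_assistant_message(messages, text):
    """Append an assistant turn to the list in place."""
    assistant_message = {
        "role": "assistant",
        "content": [
            {"text": text}
        ]
    }
    messages.append(assistant_message)

def chat(messages):
    """Send the whole message list and return the text of the first content block."""
    response = client.converse(
        modelId=model_id,
        messages=messages
    )
    return response["output"]["message"]["content"][0]["text"]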

Implementing Multi-Turn Conversations

Here's how to build a conversation step by step:

python
# Make a starting list of messages
messages = []

# Add in the initial user question of "What's 1+1?"
add_user_message(messages, "What's 1+1?")

# Pass the list of messages into chat to get an answer
answer = chat(messages)

# Take the answer and add it as an assistant message into our list
add_assistant_message(messages, answer)

# Add in the user's follow-up question
add_user_message(messages, "And 3 more added to that?")

# Call chat again with the list of messages to get a final answer
answer = chat(messages)
print(answer)

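Because the second call includes the first question and its answer, Claude has the full context and can respond appropriately. The exact wording varies, but the reply looks something like: "Starting with the result of 1+1 = 2, if we add 3 more to that, we get: 2 + 3 = 5"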
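
Since every turn repeats the same add, call, add sequence, one option is to wrap it in a single function. This is a minimal sketch: ask is a hypothetical helper, and FakeClient is a hypothetical stand-in that returns canned replies in the response shape used in this lesson, so the example runs without AWS access.

```python
class FakeClient:
    """Hypothetical stand-in for the Bedrock client; returns canned replies."""

    def __init__(self, replies):
        self._replies = iter(replies)
        self.request_sizes = []  # Number of messages received per call

    def converse(self, modelId, messages):
        self.request_sizes.append(len(messages))
        text = next(self._replies)
        return {
            "output": {
                "message": {"role": "assistant", "content": [{"text": text}]}
            }
        }


def ask(client, model_id, messages, text):
    """Hypothetical helper: run one full turn and record it in `messages`."""
    user_message = {"role": "user", "content": [{"text": text}]}
    # Send a new list so `messages` is unchanged if the call raises
    response = client.converse(modelId=model_id, messages=messages + [user_message])
    answer = response["output"]["message"]["content"][0]["text"]
    messages.append(user_message)
    messages.append({"role": "assistant", "content": [{"text": answer}]})
    return answer


client = FakeClient(["1 + 1 is 2.", "2 + 3 = 5"])
messages = []
ask(client, "placeholder-model-id", messages, "What's 1+1?")  # Placeholder ID
answer = ask(client, "placeholder-model-id", messages, "And 3 more added to that?")

print(answer)                # 2 + 3 = 5
print(client.request_sizes)  # [1, 3]
```

Updating the list only after a successful call means a failed request can be retried without leaving an unanswered user message in the history.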

Message Role Alternation

When building your message list, always make sure the roles alternate between user and assistant:

[Figure: Four alternating messages: user "What's 1 + 1?", assistant "1 + 1 is 2.", user "And 3 more?", assistant "3 + 2 is 5".]

Your conversation should follow the pattern: user → assistant → user → assistant. Never have two user messages in a row or two assistant messages in a row. This alternating pattern is required by the API and reflects natural conversation flow.
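
A small local check can catch ordering mistakes before a request goes out. In this sketch, roles_alternate is a hypothetical helper (not part of the API) that tests the user → assistant pattern described above, assuming the list starts with a user message.

```python
def roles_alternate(messages):
    """Hypothetical check: user at even positions, assistant at odd positions."""
    expected = ("user", "assistant")
    return all(
        message["role"] == expected[i % 2] for i, message in enumerate(messages)
    )


def make_message(role, text):
    """Hypothetical shortcut for building one message."""
    return {"role": role, "content": [{"text": text}]}


valid = [
    make_message("user", "What's 1 + 1?"),
    make_message("assistant", "1 + 1 is 2."),
    make_message("user", "And 3 more?"),
]

# The assistant reply was never appended, so two user messages are adjacent
invalid = [
    make_message("user", "What's 1 + 1?"),
    make_message("user", "And 3 more?"),
]

print(roles_alternate(valid))    # True
print(roles_alternate(invalid))  # False
```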

While this manual message management might seem tedious at first, you'll quickly get used to it. This pattern is fundamental to building any application that needs to maintain conversational context with Claude.