Multi-Turn Conversations with Tools

Lesson 27 · 9 min

Building multi-turn conversations with tool use means handling two kinds of response from Claude. On any given turn, Claude might ask to use a tool, or it might answer directly. Your code needs to tell the two apart and react correctly to each.

The Problem with Simple Tool Integration

If you append tool results after every response, you'll run into trouble. When Claude answers a simple question like "What is 1+1?", it doesn't request any tools, so there are no results to send back. If your code processes tool results anyway, it adds an empty message to your conversation history.

The solution is to check the stop reason that comes back with every Claude response (the stopReason field, which the code in this lesson stores as stop_reason). It tells you why Claude stopped generating: for example, because it finished its answer or because it wants to use a tool.
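
Here is a minimal sketch of the difference the check makes. The fake_run_tools helper is hypothetical, and the message shape (a role plus a list of content parts, with tool requests under a "toolUse" key) is an assumption based on the Amazon Bedrock Converse format.

```python
def fake_run_tools(parts):
    # Hypothetical stand-in: one placeholder result per tool request.
    # Assumption: tool requests are parts that carry a "toolUse" key.
    return [
        {"toolResult": {"toolUseId": p["toolUse"]["toolUseId"]}}
        for p in parts
        if "toolUse" in p
    ]


# A hand-written direct answer that contains no tool requests.
parts = [{"text": "1 + 1 = 2"}]
stop_reason = "end_turn"

# Without the check, a user message with no content is appended.
unguarded = []
unguarded.append({"role": "user", "content": fake_run_tools(parts)})

# With the check, the history is left alone.
guarded = []
if stop_reason == "tool_use":
    guarded.append({"role": "user", "content": fake_run_tools(parts)})

print(unguarded)  # [{'role': 'user', 'content': []}]
print(guarded)    # []
```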

Stop Reasons

[Figure: table of the four stop reasons listed below, with the workflow step bar highlighting "Call Claude with JSON Schema".]

Claude can stop for several reasons:

  • "tool_use" - The model wants to call a tool
  • "end_turn" - The model finished generating its response
  • "max_tokens" - The model hit the output token limit, so the response may be cut off
  • "stop_sequence" - The model generated a stop sequence you provided
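
One way to act on these values is to map each one to a next step. In this sketch, the next_action function and the action names are hypothetical; only the four stop reason strings come from the list above.

```python
def next_action(stop_reason):
    # Hypothetical action names, chosen for illustration.
    actions = {
        "tool_use": "run_tools",          # the only case that continues the exchange
        "end_turn": "finish",
        "max_tokens": "warn_truncated",   # the text may end mid-sentence
        "stop_sequence": "finish",
    }
    # Assumption: any other value should be looked at, not silently accepted.
    return actions.get(stop_reason, "inspect")


print(next_action("tool_use"))    # run_tools
print(next_action("max_tokens"))  # warn_truncated
```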

Improving the Chat Function

First, update your chat function to return the stop reason as well. Instead of returning the text and parts as separate values, return a single dictionary that holds all three:

python
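def chat(messages, tools=None, system=None, **kwargs):
    # ... existing code ...

    return {
        # Every content part, including any tool requests
        "parts": parts,
        # Why Claude stopped generating
        "stop_reason": response["stopReason"],
        # All text parts joined together; empty if there are none
        "text": "\n".join(p["text"] for p in parts if "text" in p),
    }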

This approach collects the text from every response part. That is safer than assuming the first part is always text, because a response can hold several text parts or consist only of a tool request.
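
You can try the extraction without calling the API. This sketch moves it into a hypothetical parse_response function and feeds it a hand-written response. The path to the parts (output, message, content) and the "toolUse" fields are assumptions based on the Amazon Bedrock Converse response format, and the ID is made up.

```python
def parse_response(response):
    # Assumption: Converse-style layout for the response parts.
    parts = response["output"]["message"]["content"]
    return {
        "parts": parts,
        "stop_reason": response["stopReason"],
        "text": "\n".join(p["text"] for p in parts if "text" in p),
    }


# Hand-written response whose only part is a tool request.
response = {
    "output": {
        "message": {
            "role": "assistant",
            "content": [
                {
                    "toolUse": {
                        "toolUseId": "example-id",
                        "name": "get_current_datetime",
                        "input": {},
                    }
                }
            ],
        }
    },
    "stopReason": "tool_use",
}

result = parse_response(response)
print(repr(result["text"]))   # ''
print(result["stop_reason"])  # tool_use
```

Reading parts[0]["text"] on this response would raise a KeyError, while the filtered join returns an empty string.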

Building a Conversation Loop

Create a function that handles the full conversation flow:

python
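def run_conversation(messages):
    while True:
        # Send the full history along with the available tool schemas
        result = chat(messages, tools=[get_current_datetime_schema])

        # Record every part of the reply, including any tool requests
        add_assistant_message(messages, result["parts"])
        if result["text"]:
            print(result["text"])

        # Any stop reason other than tool use ends the loop
        if result["stop_reason"] != "tool_use":
            break

        # Run the requested tools and send the results back as a user message
        tool_result_parts = run_tools(result["parts"])
        add_user_message(messages, tool_result_parts)

    return messages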

This loop continues until Claude stops for a reason other than tool use. Each iteration:

  1. Sends the current messages to Claude
  2. Adds Claude's response to the message history
  3. Checks if Claude wants to use a tool
  4. If so, runs the tools and adds results back to the conversation
  5. If not, exits the loop
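
Steps 2 and 4 rely on add_assistant_message and add_user_message, whose bodies aren't shown in this lesson. Since add_user_message receives a plain string for questions and a list of parts for tool results, it has to accept both. The sketch below is one possible version; the to_parts helper is hypothetical, and the message shape is an assumption based on the Amazon Bedrock Converse format.

```python
def to_parts(content):
    # Hypothetical helper: wrap a string as one text part, pass lists through.
    if isinstance(content, str):
        return [{"text": content}]
    return content


def add_user_message(messages, content):
    # Assumption: each message is a role plus a list of content parts.
    messages.append({"role": "user", "content": to_parts(content)})


def add_assistant_message(messages, content):
    messages.append({"role": "assistant", "content": to_parts(content)})


messages = []
add_user_message(messages, "What is 1+1?")            # plain string
add_assistant_message(messages, [{"text": "2"}])      # list of parts
print(messages[0])  # {'role': 'user', 'content': [{'text': 'What is 1+1?'}]}
```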

Testing the Implementation

Test the loop with one question that needs a tool and one that doesn't:

python
# Tool-requiring question
messages = []
add_user_message(messages, "What time is it?")
run_conversation(messages)

# Simple question
messages = []
add_user_message(messages, "What is 1+1?")
run_conversation(messages)

For the time question, Claude should request the datetime tool, so the loop makes a second call to deliver the result. For the math question, it should answer directly, and the loop exits after one call. In both cases the stop reason decides which path the loop takes.
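
To see both paths without calling the API, you can replace chat with scripted replies. Everything in this sketch is illustrative: run_scripted, the max_turns cap, the replies, and the tool output are hypothetical, and the "toolUse" and "toolResult" shapes are assumptions based on the Amazon Bedrock Converse format.

```python
def run_scripted(question, script, max_turns=5):
    # Hypothetical test harness: each entry in script stands in for one chat call.
    messages = [{"role": "user", "content": [{"text": question}]}]
    for result in script[:max_turns]:
        messages.append({"role": "assistant", "content": result["parts"]})
        if result["stop_reason"] != "tool_use":
            break
        # Made-up tool output, one result per request.
        tool_results = [
            {
                "toolResult": {
                    "toolUseId": p["toolUse"]["toolUseId"],
                    "content": [{"text": "12:00"}],
                }
            }
            for p in result["parts"]
            if "toolUse" in p
        ]
        messages.append({"role": "user", "content": tool_results})
    return messages


request = {"toolUseId": "t1", "name": "get_current_datetime", "input": {}}
time_script = [
    {"parts": [{"toolUse": request}], "stop_reason": "tool_use"},
    {"parts": [{"text": "It is 12:00."}], "stop_reason": "end_turn"},
]
math_script = [{"parts": [{"text": "2"}], "stop_reason": "end_turn"}]

time_roles = [m["role"] for m in run_scripted("What time is it?", time_script)]
math_roles = [m["role"] for m in run_scripted("What is 1+1?", math_script)]
print(time_roles)  # ['user', 'assistant', 'user', 'assistant']
print(math_roles)  # ['user', 'assistant']
```

The max_turns cap is an extra safeguard: a while True loop has no upper bound if the model keeps requesting tools.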

This pattern scales as you add more tools. Pass the extra schemas to chat and have run_tools handle each tool by name; the loop's control flow stays the same and handles any combination of tool use and direct responses.
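
As a rough sketch of how run_tools might support several tools, a lookup table can map each tool name to a function. The TOOLS table, add_numbers, and the body of get_current_datetime are hypothetical, and the request and result fields are assumptions based on the Amazon Bedrock Converse format.

```python
from datetime import datetime


def get_current_datetime(date_format="%Y-%m-%d %H:%M:%S"):
    # Hypothetical body and parameter for the datetime tool.
    return datetime.now().strftime(date_format)


def add_numbers(a, b):
    # Hypothetical second tool.
    return a + b


TOOLS = {"get_current_datetime": get_current_datetime, "add_numbers": add_numbers}


def run_tools(parts):
    results = []
    for part in parts:
        if "toolUse" not in part:
            continue  # skip text parts
        request = part["toolUse"]
        try:
            output = TOOLS[request["name"]](**request["input"])
            status = "success"
        except Exception as exc:
            # Report unknown tools and tool failures instead of crashing the loop.
            output = f"Tool failed: {exc!r}"
            status = "error"
        # Assumption: Converse-style result, matched to its request by ID.
        results.append({
            "toolResult": {
                "toolUseId": request["toolUseId"],
                "content": [{"text": str(output)}],
                "status": status,
            }
        })
    return results


results = run_tools([
    {"text": "Let me check."},
    {"toolUse": {"toolUseId": "a", "name": "add_numbers", "input": {"a": 1, "b": 1}}},
    {"toolUse": {"toolUseId": "b", "name": "missing_tool", "input": {}}},
])
print([r["toolResult"]["status"] for r in results])  # ['success', 'error']
```

With this layout, a new tool needs one entry in the table and one more schema in the list passed to chat.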