Claude comes in three model families, each optimized for different priorities. All three share Claude's core capabilities: text generation, coding, image analysis, and other tasks. The key difference is how they balance intelligence, speed, and cost. The examples in this course use Claude Haiku 4.5.

Claude Opus

Opus delivers Claude's highest level of intelligence. It's designed for complex scenarios that require sophisticated reasoning and planning capabilities.

Opus excels at working independently on complex projects for extended periods. It can manage multi-step processes and juggle varied requirements with little human intervention. The model also supports reasoning: it can respond quickly to simple tasks or spend more time thinking through harder problems before it answers.

The trade-off is moderate latency and higher cost: compared with the other two families, you pay more and wait longer for that extra intelligence.

Claude Sonnet

Sonnet sits in the sweet spot of Claude's lineup, offering a balanced combination of intelligence, speed, and cost that works well for most practical applications.

What makes Sonnet particularly valuable is that it pairs strong coding skills with fast text generation. Many developers appreciate its ability to make precise edits to complex codebases without breaking existing functionality.

Claude Haiku

Haiku is Claude's fastest model, built specifically for applications where response time is critical. It's optimized for speed and cost efficiency rather than maximum intelligence.

Haiku does support reasoning: Claude Haiku 4.5 can think through harder problems when you enable extended thinking with a token budget. The difference from Opus and Sonnet is that Haiku won't decide on its own how much reasoning a request needs. In practice, it's ideal for user-facing applications that need real-time interactions, with extended thinking in reserve for the occasional harder task.
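To make this concrete, here is a minimal sketch of a Messages API request body with extended thinking switched on only when you ask for it. It builds the body without sending it. The `build_request` helper is hypothetical, and the model ID `claude-haiku-4-5`, the shape of the `thinking` field, and the 1,024-token minimum budget are assumptions to check against the current API documentation.

```python
import json
from typing import Optional

# Assumption: model ID for Claude Haiku 4.5; confirm it in the current docs.
MODEL = "claude-haiku-4-5"
# Assumption: smallest thinking budget the API accepts.
MIN_THINKING_BUDGET = 1024


def build_request(
    prompt: str,
    thinking_budget: Optional[int] = None,
    answer_tokens: int = 1024,
) -> dict:
    """Hypothetical helper: build a request body, with thinking only on request."""
    body = {
        "model": MODEL,
        "max_tokens": answer_tokens,
        "messages": [{"role": "user", "content": prompt}],
    }
    if thinking_budget is not None:
        if thinking_budget < MIN_THINKING_BUDGET:
            raise ValueError(f"thinking_budget must be >= {MIN_THINKING_BUDGET}")
        # Assumption: field shape for enabling extended thinking.
        body["thinking"] = {"type": "enabled", "budget_tokens": thinking_budget}
        # Assumption: thinking tokens count toward max_tokens, so leave
        # room for the visible answer on top of the budget.
        body["max_tokens"] = thinking_budget + answer_tokens
    return body


# A quick, real-time request: no thinking field at all.
fast = build_request("Say hello in French.")
# An occasional harder task: the caller picks the budget explicitly.
deep = build_request("Find the bug in this scheduling logic.", thinking_budget=4096)

print(json.dumps(fast, indent=2))
print(json.dumps(deep, indent=2))
```

Note that your code, not the model, decides which requests get a thinking budget and how large it is.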

Choosing the Right Model

Model selection comes down to trading intelligence against speed and cost. Here's how to decide:

  • Choose Opus when intelligence is your top priority. For complex tasks that require strong reasoning, it's worth putting quality ahead of speed and cost.
  • Choose Haiku when speed matters most. It suits real-time user interactions and high-volume processing where you need the fastest possible responses.
  • Choose Sonnet when you need balance. Most applications benefit from Sonnet's combination of intelligence, speed, and reasonable cost.
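These three rules can be sketched as a small decision function. The function and parameter names are hypothetical, and the tie-break (reasoning wins when a task needs both deep reasoning and speed) is an assumption you may want to reverse for your own application.

```python
def choose_family(needs_deep_reasoning: bool, speed_is_critical: bool) -> str:
    """Hypothetical helper: map a task's priorities to a Claude model family."""
    # Assumption: when both flags are set, answer quality takes precedence.
    if needs_deep_reasoning:
        return "opus"
    if speed_is_critical:
        return "haiku"
    # Neither extreme dominates, so fall back to the balanced option.
    return "sonnet"


print(choose_family(needs_deep_reasoning=True, speed_is_critical=False))   # opus
print(choose_family(needs_deep_reasoning=False, speed_is_critical=True))   # haiku
print(choose_family(needs_deep_reasoning=False, speed_is_critical=False))  # sonnet
```

Sonnet is the fallback here because it fits most applications; a task only moves to Opus or Haiku when one priority clearly outweighs the others.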

Using Multiple Models

Many teams don't stick to just one model. Instead, they use different models for different parts of the same application:

  • Haiku for user-facing interactions where speed is crucial
  • Sonnet for main business logic
  • Opus for complex tasks requiring deeper reasoning

This approach lets you optimize each part of your application for its specific requirements while managing overall costs and performance.
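One simple way to wire this up is a routing table that maps each part of the application to a model family. The sketch below assumes a hypothetical customer support app: the component names and the `model_for` helper are made up for illustration, the Haiku ID is an assumption, and the Sonnet and Opus IDs are placeholders to replace with real ones from the API documentation.

```python
# Assumption: the Haiku ID should be confirmed in the current docs.
# The Sonnet and Opus entries are placeholders, not real model IDs.
MODEL_IDS = {
    "haiku": "claude-haiku-4-5",
    "sonnet": "<sonnet-model-id>",
    "opus": "<opus-model-id>",
}

# Hypothetical components of a support app, each assigned a model family.
ROUTES = {
    "live_chat": "haiku",             # user-facing, speed is crucial
    "refund_processing": "sonnet",    # main business logic
    "root_cause_analysis": "opus",    # complex task, deeper reasoning
}


def model_for(component: str) -> str:
    """Hypothetical helper: return the model ID a component should call."""
    # Assumption: unlisted components default to the balanced family.
    family = ROUTES.get(component, "sonnet")
    return MODEL_IDS[family]


for name in ("live_chat", "root_cause_analysis", "weekly_report"):
    print(f"{name} -> {model_for(name)}")
```

Keeping both tables in one place means you can move a component to another family, or upgrade a model version, without touching the code that makes the requests.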