Running multiple instances of Claude Code in parallel is one of the biggest productivity gains available to you. Because each Claude Code session is lightweight, you can start several at once, assign each a different task, and let them work simultaneously. In effect, you get a team of virtual software engineers working on your project.

The Challenge: File Conflicts

The main problem with parallel instances is that they might modify the same files at the same time. Because no instance knows what the others are doing, one can overwrite another's edits or build on code that has since changed, leaving you with conflicting or invalid code.
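
A simplified sketch of this failure, assuming two hypothetical instances, A and B, that each read a shared file and later write back the whole file. The file contents are made up, and this models the general hazard rather than how Claude Code edits files internally.

```shell
# One shared project directory with a single (hypothetical) file.
dir=$(mktemp -d)
echo "def main(): pass" > "$dir/main.py"

# Both instances read the same original version before either one writes.
seen_by_a=$(cat "$dir/main.py")
seen_by_b=$(cat "$dir/main.py")

# Assumption: each instance rewrites the whole file from the version it read.
printf '%s\n# logging added by A\n' "$seen_by_a" > "$dir/main.py"
printf '%s\n# pptx support added by B\n' "$seen_by_b" > "$dir/main.py"

# Only B's change survives; A's edit was overwritten without any error.
cat "$dir/main.py"
```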

[Figure: Three Claude Code instances working on one project: "Add logging", "Support .pptx files", "Investigate failing test".]

The solution is to give each Claude instance its own workspace. Each instance makes its changes in a separate copy of your project, and those changes are merged back into the main project once the task is done.

[Figure: Four Claude Code instances, each with its own copy of your project, for tasks such as "Define a resource" and "Add logging".]

Git Worktrees

Git worktrees are a natural fit for this workflow. If your project is already managed by Git, you can use them immediately. Worktrees extend Git's branching model by letting you check out several branches at once, each in its own directory on your machine. All of those directories share one repository history, and a new worktree starts with only the files Git tracks.

[Figure: Branch feature_a in Folder One and feature_b in Folder Two, each with the same main.py, tools/document.py and tools/math.py.]

Each worktree has its own branch checked out. You can have one folder for feature A and another for feature B, each containing a full checkout of your codebase. You then run a separate Claude Code instance in each worktree, so edits made by one instance never touch the files another is working on.
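
A minimal sketch of that setup, assuming Git 2.28 or newer. It builds a throwaway repository (the identity and file contents are placeholders), adds two worktrees under .trees, and shows that an edit in one is invisible to the other.

```shell
# Throwaway repository standing in for your project (placeholder identity).
cd "$(mktemp -d)" || exit 1
git init -q -b main
git config user.name "Demo"
git config user.email "demo@example.com"
echo "print('hello')" > main.py
echo ".trees/" > .gitignore   # keep worktree folders out of git status
git add main.py .gitignore
git commit -q -m "Initial commit"

# Create one new branch per feature, each checked out in its own folder.
git worktree add -q -b feature_a .trees/feature_a
git worktree add -q -b feature_b .trees/feature_b

# Edit main.py in feature_a only.
echo "# work for feature A" >> .trees/feature_a/main.py

git -C .trees/feature_a status --porcelain   # reports main.py as modified
git -C .trees/feature_b status --porcelain   # reports nothing
git worktree list                            # main checkout plus both worktrees
```

By default, Git refuses to check out a branch that is already checked out in another worktree, which helps keep two instances off the same branch.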

[Figure: Diagram of the feature_a and feature_b worktree branches, each with one commit, merging back into the main branch.]

Once a Claude instance finishes its feature, you commit the work in its worktree and merge that branch back into your main branch, just as you would any other Git branch.
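
One way that commit-and-merge step might look by hand, assuming Git 2.28 or newer and a main branch named main. The repository, identity, and contents of tools/math.py are placeholders, and the cleanup at the end is optional.

```shell
# Throwaway repository with one worktree (placeholder identity).
cd "$(mktemp -d)" || exit 1
git init -q -b main
git config user.name "Demo"
git config user.email "demo@example.com"
echo ".trees/" > .gitignore
git add .gitignore
git commit -q -m "Initial commit"
git worktree add -q -b feature_a .trees/feature_a

# Hypothetical finished work, committed inside the worktree.
mkdir -p .trees/feature_a/tools
echo "def add(a, b): return a + b" > .trees/feature_a/tools/math.py
git -C .trees/feature_a add tools/math.py
git -C .trees/feature_a commit -q -m "Add math tool"

# From the main checkout, merge the branch. No push or pull is needed
# because both folders share the same repository.
git merge -q --no-ff -m "Merge feature_a" feature_a

# Optional cleanup: delete the worktree folder, then the merged branch.
git worktree remove .trees/feature_a
git branch -q -d feature_a
```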

[Figure: Prompt to create a worktree named feature_a in the .trees folder, stop if it exists, symlink .venv, and launch VS Code.]

Automating Worktree Creation

This might sound like a lot to manage, but you can delegate the setup to Claude Code itself. Write a prompt that asks Claude to:

  1. Create a new git worktree in a specific folder
  2. Symlink dependencies that aren't tracked by Git
  3. Launch a new VS Code instance in that directory
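
The steps above roughly correspond to the commands sketched below, though the commands Claude actually runs may differ. The function name is illustrative, and the sketch assumes .venv is the only untracked dependency and lives in the project root.

```shell
# Hypothetical helper: create_worktree <name>, run from the main checkout.
create_worktree() {
    name=$1
    root=$(git rev-parse --show-toplevel) || return 1
    dir="$root/.trees/$name"

    # Stop if a worktree folder with this name already exists.
    if [ -e "$dir" ]; then
        echo "Worktree already exists: $dir" >&2
        return 1
    fi

    # 1. Create a new branch and check it out in its own folder.
    git -C "$root" worktree add -q -b "$name" "$dir" || return 1

    # 2. Assumption: .venv is the untracked dependency. Link it, don't copy it.
    if [ -d "$root/.venv" ]; then
        ln -s "$root/.venv" "$dir/.venv" || return 1
    fi

    # 3. Open the folder in VS Code if the "code" command is on the PATH.
    if command -v code >/dev/null 2>&1; then
        code "$dir"
    fi
}
```

For example, create_worktree feature_a sets up .trees/feature_a. If your .gitignore lists .venv/ with a trailing slash, the pattern will not match the symlink, so list it as .venv instead.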

[Figure: Prompt to create a worktree named feature_a in .trees: stop if it exists, symlink .venv, launch VS Code with "code".]

Custom Commands

Rather than copying and pasting long prompts every time, you can save them as custom slash commands in Claude Code. To create one, add a .md file containing your prompt to .claude/commands. The file name becomes the command name.

[Figure: A second VS Code window named feature_a, running Claude Code in the worktree copy of the project files.]

The custom command can reference $ARGUMENTS, which gets replaced with whatever arguments you pass to your command. For example:

  • /project:create_worktree feature_a creates a worktree named "feature_a"
  • /project:create_worktree develop creates a worktree named "develop"
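
A sketch of what create_worktree.md could contain. The prompt wording is an assumption based on the steps described in this lesson, and the sed line only previews the substitution; Claude Code performs the real replacement when you run the command.

```shell
# Scratch folder for the demo; in practice, run this in your project root.
cd "$(mktemp -d)" || exit 1
mkdir -p .claude/commands

# Quoting 'EOF' stops the shell from expanding $ARGUMENTS while writing the file.
# The prompt text is illustrative wording.
cat > .claude/commands/create_worktree.md <<'EOF'
Create a new git worktree named $ARGUMENTS in the .trees folder.

1. If .trees/$ARGUMENTS already exists, stop and tell me.
2. Create the worktree at .trees/$ARGUMENTS on a new branch named $ARGUMENTS.
3. Symlink .venv from the project root into the new worktree.
4. Launch VS Code in the new worktree with the "code" command.
EOF

# Preview the prompt as it would read with feature_a as the argument.
preview=$(sed 's/\$ARGUMENTS/feature_a/g' .claude/commands/create_worktree.md)
printf '%s\n' "$preview"
```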

Parallel Development in Action

Here's how the complete workflow looks in practice. Start by creating one worktree per feature:

[Figure: Four VS Code windows with the same project files, labeled "Document tests", "Add Logging", "Add notes tool", "Add math tool".]

Each Claude instance works on its assigned task:

  • Update document tests
  • Add logging
  • Add note-taking tools
  • Add a subtract tool
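
A rough sketch of setting up all four workspaces in one pass, assuming Git 2.28 or newer. The branch names are hypothetical labels for the tasks above, and the throwaway repository stands in for your project.

```shell
# Throwaway repository standing in for your project (placeholder identity).
cd "$(mktemp -d)" || exit 1
git init -q -b main
git config user.name "Demo"
git config user.email "demo@example.com"
echo ".trees/" > .gitignore
git add .gitignore
git commit -q -m "Initial commit"

# Hypothetical branch names, one per task. Each branch starts from main.
for task in document_tests add_logging notes_tool subtract_tool; do
    git worktree add -q -b "$task" ".trees/$task" main
    # Print the command to run in a separate terminal or VS Code window.
    echo "cd .trees/$task && claude"
done
```

Choosing tasks that mostly touch different files tends to keep the later merges simple.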

[Figure: Prompt to merge the $ARGUMENTS worktree in .trees/$ARGUMENTS, using commands such as "git status" to list merge conflicts.]

Merging Changes

When the features are complete, you can automate the merge process too. Create another custom command that tells Claude to:

  1. Change into the worktree directory
  2. Examine the latest commit
  3. Change back to the root directory
  4. Merge the worktree branch
  5. Handle any merge conflicts automatically
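
These steps could be saved as merge_worktree.md along the lines below. The wording is an assumption rather than the exact prompt from this lesson, and it assumes each branch has the same name as its worktree folder.

```shell
# Scratch folder for the demo; in practice, run this in your project root.
cd "$(mktemp -d)" || exit 1
mkdir -p .claude/commands

# Illustrative wording. Assumption: branch name matches the folder name.
# Quoting 'EOF' keeps $ARGUMENTS literal in the saved file.
cat > .claude/commands/merge_worktree.md <<'EOF'
Merge the $ARGUMENTS worktree in .trees/$ARGUMENTS into the current branch.

1. Change into .trees/$ARGUMENTS.
2. Examine the latest commit with "git show" to understand the change.
3. Change back to the root directory.
4. Run "git merge $ARGUMENTS".
5. If the merge stops, list conflicts with "git status", resolve each one
   so that both sides' intent is kept, then stage and commit the result.
EOF
```

Step 2 matters because it gives Claude context about what the branch was meant to do before any conflict appears.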

[Figure: VS Code with create_worktree.md and merge_worktree.md in .claude/commands, and Claude Code running in the terminal.]

When two branches change the same lines, Claude can resolve the conflict by working out what each branch was trying to do and combining the changes.
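
To make that concrete, here is a small sketch of a conflict between two hypothetical branches that edit the same line, assuming Git 2.28 or newer. The hard-coded resolution stands in for the edit Claude might make after reading both changes.

```shell
# Throwaway repository with a made-up tool list (placeholder identity).
cd "$(mktemp -d)" || exit 1
git init -q -b main
git config user.name "Demo"
git config user.email "demo@example.com"
echo ".trees/" > .gitignore
echo 'TOOLS = []' > main.py
git add .gitignore main.py
git commit -q -m "Initial commit"

# Two hypothetical branches change the same line in different ways.
git worktree add -q -b notes_tool .trees/notes_tool
git worktree add -q -b subtract_tool .trees/subtract_tool
echo 'TOOLS = ["notes"]' > .trees/notes_tool/main.py
git -C .trees/notes_tool commit -q -am "Add notes tool"
echo 'TOOLS = ["subtract"]' > .trees/subtract_tool/main.py
git -C .trees/subtract_tool commit -q -am "Add subtract tool"

git merge -q notes_tool            # fast-forwards cleanly
if ! git merge -q subtract_tool; then
    # List the files Git could not merge on its own.
    conflicts=$(git diff --name-only --diff-filter=U)
    echo "Conflicts in: $conflicts"

    # Stand-in for Claude's resolution: keep both tools, then finish the merge.
    echo 'TOOLS = ["notes", "subtract"]' > main.py
    git add main.py
    git commit -q --no-edit
fi
```

Picking either side alone would have dropped a tool, which is why the resolution has to account for both branches.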

Results

This approach scales to as many parallel instances as you can supervise. Instead of building features one after another, you can have multiple Claude instances develop different parts of your project at the same time. It's like having your own team of developers, each working in an isolated environment before bringing their work together.

The productivity gains are substantial - you're essentially multiplying your development capacity by the number of parallel instances you run.