Claude can read and analyze PDF documents in much the same way it handles images: you attach the file to a message and ask about it. This supports document analysis, summarization, and question-answering workflows.

Setting Up PDF Processing

To work with PDFs, you'll make a few changes to the standard message structure. The process mirrors image handling; what differs is the content block that describes the file.

First, read your PDF file as binary data:

```python
# "rb" opens the file in binary mode, so read() returns raw bytes rather than text
with open("./earth.pdf", "rb") as f:
    file_bytes = f.read()
```

Document Message Structure

Instead of an "image" object, a PDF message uses a "document" object with three required fields: "format", "name", and "source". The text prompt follows as a second content block:

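```python
# messages (the conversation list) and add_user_message are defined elsewhere
add_user_message(
    messages,
    [
        # The PDF itself
        {"document": {"format": "pdf", "name": "earth", "source": {"bytes": file_bytes}}},
        # The instruction that applies to it
        {"text": "Summarize this document in one sentence"},
    ],
)
```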
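
The snippet above calls add_user_message without defining it. Here is a minimal sketch of what such a helper might look like, assuming each turn is a dictionary with "role" and "content" keys. The helper's body and the placeholder bytes are assumptions, so your own version may differ.

```python
def add_user_message(messages, content):
    """Append a user turn to the conversation (assumed implementation)."""
    # Wrap a plain string so "content" is always a list of blocks
    if isinstance(content, str):
        content = [{"text": content}]
    # Assumption: a turn is {"role": ..., "content": [...]}
    messages.append({"role": "user", "content": content})


messages = []
file_bytes = b"%PDF-1.4 placeholder"  # hypothetical stand-in for a real file's bytes

add_user_message(
    messages,
    [
        {"document": {"format": "pdf", "name": "earth", "source": {"bytes": file_bytes}}},
        {"text": "Summarize this document in one sentence"},
    ],
)
```

Accepting either a string or a list lets the same helper serve text-only turns and turns that carry a document.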

Key points about the document structure:

  • Use "document" instead of "image"
  • Set "format": "pdf"
  • Set "name" to the filename without its extension ("earth" for earth.pdf)
  • Put the raw file bytes in "source", under the "bytes" key
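
These points can be collected into one small function. In this sketch, pdf_block is a hypothetical name, and the name cleanup assumes the API accepts only letters, digits, single spaces, hyphens, parentheses, and square brackets in "name". Check that rule against your provider's documentation.

```python
import re
from pathlib import Path


def pdf_block(path, file_bytes):
    """Build a "document" content block for a PDF (hypothetical helper)."""
    stem = Path(path).stem  # filename without directory or extension
    # Assumption: other characters are rejected, so collapse each run into one space
    name = re.sub(r"[^A-Za-z0-9()\[\]-]+", " ", stem).strip() or "document"
    return {"document": {"format": "pdf", "name": name, "source": {"bytes": file_bytes}}}


block = pdf_block("./earth.pdf", b"%PDF-1.4 placeholder")  # placeholder bytes
print(block["document"]["name"])  # earth
```

Deriving the name from the path avoids hard-coding it for every new file.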

When you send the message, Claude analyzes the entire PDF and responds to the prompt. In this case, it summarized the Wikipedia article on Earth, a multi-page document with a complex layout, images, and structured information.
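
Building the message does not send it. The "document" block shape used here appears to match the Amazon Bedrock Converse API, so this minimal sketch assumes that API. The function name get_reply is hypothetical, and the client and model ID are left for you to supply.

```python
def get_reply(client, model_id, messages):
    """Send the conversation and return the reply text (hypothetical helper).

    Assumption: client is a boto3 "bedrock-runtime" client exposing converse().
    """
    response = client.converse(modelId=model_id, messages=messages)
    blocks = response["output"]["message"]["content"]
    # The reply is a list of content blocks; keep only the text ones
    return "".join(block["text"] for block in blocks if "text" in block)
```

Under that assumption, you would create the client with boto3.client("bedrock-runtime") and call get_reply(client, model_id, messages) with the ID of a Claude model your account can access.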

What Claude Can Do with PDFs

With a PDF attached, Claude can:

  • Extract and summarize key information
  • Answer specific questions about document content
  • Analyze document structure and formatting
  • Process multi-page documents in a single request
  • Work with PDFs containing both text and images
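
Several of these tasks can share one conversation. One way to do that, sketched here assuming a Bedrock Converse-style client, is to attach the PDF to the first turn only and keep it in the history for follow-up questions. The name ask_about_pdf and its parameters are hypothetical.

```python
def ask_about_pdf(client, model_id, name, file_bytes, questions):
    """Ask several questions about one PDF in sequence (hypothetical helper).

    Assumption: client.converse() takes modelId and messages and returns the
    assistant turn under response["output"]["message"].
    """
    document = {"document": {"format": "pdf", "name": name, "source": {"bytes": file_bytes}}}
    messages, answers = [], []
    for index, question in enumerate(questions):
        # Only the first turn carries the document; later turns see it via the history
        content = [document, {"text": question}] if index == 0 else [{"text": question}]
        messages.append({"role": "user", "content": content})

        reply = client.converse(modelId=model_id, messages=messages)["output"]["message"]
        messages.append(reply)  # keep user and assistant turns alternating
        answers.append("".join(b["text"] for b in reply["content"] if "text" in b))
    return answers
```

Because the full history goes out with every call, the PDF is still sent each time even though it appears in the list only once.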

PDF processing also combines with other features such as citations, which let Claude point to the specific parts of the document that support its response. That traceability is particularly useful for research, document analysis, and content extraction workflows.
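
As a rough sketch of how citations might be requested, the code below assumes the "document" object accepts a "citations" field with an "enabled" flag. Both that field and the helper name with_citations are assumptions here, so confirm the exact shape in the current API reference.

```python
def with_citations(block):
    """Return a copy of a document block that requests citations (hypothetical helper)."""
    # Assumption: citations are switched on per document via {"enabled": True}
    return {"document": {**block["document"], "citations": {"enabled": True}}}


pdf = {"document": {"format": "pdf", "name": "earth", "source": {"bytes": b"%PDF-1.4 placeholder"}}}
content = [with_citations(pdf), {"text": "How old is Earth?"}]  # example question
```

Returning a new dictionary leaves the original block unchanged, so it can still be reused without citations.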