We're going to build our own CLI-based chatbot to better understand how MCP clients and servers work together. This hands-on project will give you practical experience with both sides of the MCP architecture.

What We're Building

Our chatbot will be a command-line interface that allows users to chat with a set of documents. Here's what the system will include:

  • A CLI-based chatbot interface
  • Document reading and editing capabilities for Claude
  • Document "mention" functionality using @doc_name syntax
  • Command execution with /command_name syntax
  • A collection of fake documents stored in memory
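
To make the @doc_name and /command_name syntax concrete, here is a minimal sketch of how a chatbot might classify each line the user types. The names ParsedInput and parse_input, the /summarize command, and the rule for which characters a document name can contain are all assumptions for illustration.

```python
import re
from dataclasses import dataclass, field
from typing import List, Optional

# Assumption: a mention is "@" at the start of a word, followed by a name
# made of word characters or hyphens, with optional dot-separated parts.
MENTION = re.compile(r"(?<!\S)@([\w-]+(?:\.[\w-]+)*)")


@dataclass
class ParsedInput:
    """Hypothetical container for one line of user input."""
    text: str
    command: Optional[str] = None
    args: List[str] = field(default_factory=list)
    mentions: List[str] = field(default_factory=list)


def parse_input(line: str) -> ParsedInput:
    """Hypothetical helper: treat "/..." as a command, anything else as chat."""
    line = line.strip()
    if line.startswith("/"):
        # The first word is the command name; the remaining words are arguments.
        name, _, rest = line[1:].partition(" ")
        return ParsedInput(text=line, command=name, args=rest.split())
    return ParsedInput(text=line, mentions=MENTION.findall(line))


chat = parse_input("Compare @plan.md with @spec.md.")
print(chat.mentions)  # ['plan.md', 'spec.md']

cmd = parse_input("/summarize plan.md")  # "summarize" is a made-up command
print(cmd.command, cmd.args)  # summarize ['plan.md']
```

Requiring the @ to start a word means an email address such as someone@example.com is not mistaken for a document mention.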

For example, typing @ in a prompt lists the available documents (deposition.md, design.md, financials.md, outlook.md, plan.md and spec.md), each labeled "Resource".
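
One simple way to produce that list is to filter document names by whatever follows the @. This is a minimal sketch, assuming plain prefix matching; suggest_mentions is a hypothetical helper, while the file names and the "Resource" label come from the list above.

```python
from typing import List, Tuple

DOC_NAMES = [
    "deposition.md", "design.md", "financials.md",
    "outlook.md", "plan.md", "spec.md",
]


def suggest_mentions(text: str) -> List[Tuple[str, str]]:
    """Hypothetical helper: return (name, label) pairs for the word being typed."""
    current_word = text.rsplit(" ", 1)[-1]
    if not current_word.startswith("@"):
        return []  # The user is not typing a mention.
    prefix = current_word[1:]
    # Assumption: case-sensitive prefix matching, sorted alphabetically.
    return [(name, "Resource") for name in sorted(DOC_NAMES) if name.startswith(prefix)]


print(len(suggest_mentions("Tell me about @")))  # 6
print(suggest_mentions("Tell me about @de"))
# [('deposition.md', 'Resource'), ('design.md', 'Resource')]
```

A bare @ gives an empty prefix, which matches every name, so all six documents appear until the user types more characters.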

System Architecture

The project consists of three main components working together:

  • Our MCP Client - Handles user interaction and the chat interface
  • Our MCP Server - Provides tools for document operations
  • Document Storage - Holds an in-memory collection of various file types

Our server contains our MCP client, which exchanges messages in both directions with our MCP server. The MCP server's tools read and update four documents.
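
The path of a single request through these components can be sketched in one process. MCP messages use JSON-RPC 2.0, and tools/call is the method for invoking a tool. This is a simplified model, not an MCP SDK: the class names and the document text are assumptions, and the initialization handshake and transport are left out.

```python
import itertools
import json


class ToyServer:
    """Hypothetical stand-in for the MCP server; only it touches storage."""

    def __init__(self, docs: dict):
        self._docs = docs

    def handle(self, raw: str) -> str:
        request = json.loads(raw)
        params = request.get("params", {})
        if request["method"] != "tools/call":
            body = {"error": {"code": -32601, "message": "Method not found"}}
        elif params.get("name") != "read_doc_contents":
            body = {"error": {"code": -32602, "message": "Unknown tool"}}
        else:
            # For brevity, this assumes the requested document exists.
            text = self._docs[params["arguments"]["doc_id"]]
            body = {"result": {"content": [{"type": "text", "text": text}]}}
        return json.dumps({"jsonrpc": "2.0", "id": request["id"], **body})


class ToyClient:
    """Hypothetical stand-in for the MCP client; it only sends messages."""

    def __init__(self, send):
        self._send = send  # Any function that maps a request to a response.
        self._ids = itertools.count(1)

    def call_tool(self, name: str, arguments: dict) -> str:
        request = {
            "jsonrpc": "2.0",
            "id": next(self._ids),
            "method": "tools/call",
            "params": {"name": name, "arguments": arguments},
        }
        response = json.loads(self._send(json.dumps(request)))
        if "error" in response:
            raise RuntimeError(response["error"]["message"])
        return response["result"]["content"][0]["text"]


storage = {"plan.md": "Placeholder plan text."}  # made-up content
client = ToyClient(ToyServer(storage).handle)
print(client.call_tool("read_doc_contents", {"doc_id": "plan.md"}))  # Placeholder plan text.
```

Notice that the client never reads the storage dictionary directly. Every document operation goes through a message to the server.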

The MCP server will implement two core tools:

  • A tool to read a document's contents
  • A tool to update a document's contents

All documents (PDFs, spreadsheets, text files, markdown files) will be stored in memory rather than on disk, keeping the project simple and focused on MCP concepts.
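
As a rough idea of the logic behind these two tools, here is a minimal sketch over an in-memory dictionary. Every document is stored as a plain string regardless of its extension, and an update is a find-and-replace. All document text is hypothetical, and the code that registers these functions as MCP tools is omitted.

```python
# Every document, even a "PDF", is just a string keyed by name.
docs = {
    "plan.md": "Status: draft",
    "report.pdf": "Placeholder report text.",
}


def read_document(doc_id: str) -> str:
    """Read tool: return the full contents of one document."""
    if doc_id not in docs:
        raise ValueError(f"Doc with id {doc_id} not found")
    return docs[doc_id]


def edit_document(doc_id: str, old_str: str, new_str: str) -> None:
    """Update tool: replace every occurrence of old_str."""
    current = read_document(doc_id)  # Reuses the existence check above.
    docs[doc_id] = current.replace(old_str, new_str)


edit_document("plan.md", "draft", "final")
print(read_document("plan.md"))  # Status: final
```

Raising an error when the document does not exist tells the caller that the edit did not happen instead of failing silently. Because nothing is written to disk, all edits are lost when the process exits.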

Important Architecture Note

In real-world projects, you typically implement either an MCP client or an MCP server, not both. For example, you might:

  • Build an MCP server to distribute a service to other developers
  • Build an MCP client that connects to existing third-party MCP servers

Diagram: our server contains the MCP client, which communicates in both directions with a separate MCP server.

Our project implements both components in a single codebase purely for educational purposes, so you can see how clients and servers interact with each other.
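
Even when both sides live in one codebase, they share only messages, which is why each can be built independently. The minimal sketch below runs a toy server as a separate process and asks it for its tools with a tools/list request over standard input and output. The server source and list_tool_names are hypothetical, and a real MCP server would expect an initialization handshake first, which this sketch skips.

```python
import json
import subprocess
import sys

# Hypothetical toy server: answers every request line with a fixed tool list.
SERVER_SOURCE = """
import json, sys
for line in sys.stdin:
    request = json.loads(line)
    tools = [{"name": n, "inputSchema": {"type": "object"}}
             for n in ("read_doc_contents", "edit_document")]
    reply = {"jsonrpc": "2.0", "id": request["id"], "result": {"tools": tools}}
    print(json.dumps(reply), flush=True)
"""


def list_tool_names(command: list) -> list:
    """Hypothetical client helper: launch a server, send one request, read one reply."""
    request = {"jsonrpc": "2.0", "id": 1, "method": "tools/list"}
    completed = subprocess.run(
        command,
        input=json.dumps(request) + "\n",  # one JSON message per line
        capture_output=True,
        text=True,
        check=True,
        timeout=10,
    )
    response = json.loads(completed.stdout.splitlines()[0])
    return [tool["name"] for tool in response["result"]["tools"]]


names = list_tool_names([sys.executable, "-c", SERVER_SOURCE])
print(names)  # ['read_doc_contents', 'edit_document']
```

The client code knows only how to launch the server and which messages to send; it learns the tool names from the reply rather than importing any server code.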