Prompt caching is a feature that speeds up Claude's responses and lowers their cost by reusing computational work from previous requests. To see how it works, let's first look at what happens inside Claude during a typical request.

How Claude Normally Processes Requests

When you send a message to Claude, a lot happens behind the scenes before you get a response. Claude doesn't start generating text right away. It first does extensive work on your input message.

[Figure: A usual request. Our server sends Claude one user message, "Summarize this long text:" plus a text placeholder.]

Here's what Claude does with your message:

  • Tokenizes the prompt (splits it into small units of text)
  • Creates an embedding for each token
  • Adds context to each embedding based on the surrounding text
  • Generates output text

[Figure: Diagram marking the first three of Claude's four steps as work done on the input message only, before it returns a summary.]

The first three steps are preprocessing: they run on the input message before Claude generates any output. Once Claude sends back its response, it throws away all the computational work it just did.
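
The four steps can be sketched as a toy pipeline. Every function below is a hypothetical stand-in rather than Claude's internals: whitespace splitting replaces the tokenizer, a checksum replaces the embedding, and a running sum replaces the context step. The point is only that the intermediate results disappear when the request ends.

```python
import zlib
from itertools import accumulate


def tokenize(prompt: str) -> list[str]:
    # Assumption: whitespace splitting stands in for a real tokenizer.
    return prompt.split()


def embed(tokens: list[str]) -> list[int]:
    # Assumption: a small checksum stands in for a learned embedding.
    return [zlib.crc32(token.encode()) % 100 for token in tokens]


def add_context(embeddings: list[int]) -> list[int]:
    # Assumption: a running sum makes each value depend on earlier tokens.
    return list(accumulate(embeddings))


def generate(context: list[int]) -> str:
    # Assumption: a fixed template stands in for text generation.
    return f"Summary based on {len(context)} tokens"


def handle_request(prompt: str) -> str:
    tokens = tokenize(prompt)          # step 1: input only
    embeddings = embed(tokens)         # step 2: input only
    context = add_context(embeddings)  # step 3: input only
    # Only the reply is returned; the three local results are discarded.
    return generate(context)           # step 4: output


reply = handle_request("Summarize this long text: hello world")
print(reply)  # Summary based on 6 tokens
```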

[Figure: The four processing steps selected inside the Claude box, ready to be dragged into an empty dashed box labeled "Trash".]

The Problem with Throwing Away Work

Discarding that work is inefficient in a multi-turn conversation. Say you make a follow-up request that contains your original message, Claude's previous response, and a new message that continues the conversation.

[Figure: Follow-up request with the same "Summarize this long text" message, Claude's summary, then "The summary needs more focus on".]

When Claude sees that original message again, it has to redo all the same computational work it just threw away moments earlier. Claude essentially thinks: "I just processed this exact message and did all this work, then threw it away. Now I have to do it all over again."
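
A rough count shows how much of a follow-up request can be repeated input. This sketch assumes one token per word and uses made-up message text; `count_tokens` is a hypothetical helper, and a real tokenizer would give different numbers.

```python
def count_tokens(messages: list[dict[str, str]]) -> int:
    # Assumption: one whitespace-separated word counts as one token.
    return sum(len(message["content"].split()) for message in messages)


document = "word " * 1000  # placeholder for a long text
first_request = [
    {"role": "user", "content": "Summarize this long text: " + document},
]

# The follow-up resends the first message, then adds two short ones.
follow_up = first_request + [
    {"role": "assistant", "content": "Here is a short summary."},
    {"role": "user", "content": "Make it shorter."},
]

repeated = count_tokens(first_request)
total = count_tokens(follow_up)
print(f"{repeated} of {total} input tokens repeat the first request")
# 1004 of 1012 input tokens repeat the first request
```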

[Figure: In the follow-up request, Claude points back to the repeated first user message "Summarize this long text" it just processed.]

How Prompt Caching Solves This

Prompt caching addresses this inefficiency by saving the computational work instead of discarding it. Here's how it works:

[Figure: Initial request passing through Claude's four steps to a summary reply, next to an empty Trash box and empty Cache box.]

When Claude processes your initial request, it stores the preprocessing work in a cache instead of throwing it away. The cache acts like a lookup table that maps specific input content to the computational results produced for it.

[Figure: Cache entry pairing the user message starting "Summarize this long text" with the three preprocessing steps to reuse.]

When you make a follow-up request that begins with exactly the same content, Claude finds the match in its cache and reuses the earlier work, so only the new content has to be processed from scratch.
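
The lookup-table idea can be sketched in a few lines. `PromptCache` and its methods are hypothetical names, word splitting stands in for the real preprocessing, and keying on whole leading messages is a simplifying assumption rather than a description of Claude's implementation.

```python
class PromptCache:
    """Hypothetical cache mapping a sequence of messages to its work."""

    def __init__(self) -> None:
        self.entries: dict[tuple[str, ...], tuple[list[str], ...]] = {}
        self.messages_processed = 0

    def preprocess(self, message: str) -> list[str]:
        # Assumption: word splitting stands in for the expensive steps.
        self.messages_processed += 1
        return message.split()

    def process(self, messages: list[str]) -> int:
        """Preprocess a request and return how many messages were reused."""
        reused, work = 0, []
        # Read: look for the longest leading run of messages already cached.
        for end in range(len(messages), 0, -1):
            cached = self.entries.get(tuple(messages[:end]))
            if cached is not None:
                reused, work = end, list(cached)
                break
        # Only the messages after the cached part need fresh work.
        for message in messages[reused:]:
            work.append(self.preprocess(message))
        # Write: save the result for later requests.
        self.entries[tuple(messages)] = tuple(work)
        return reused


cache = PromptCache()
first = ["Summarize this long text: ..."]
follow_up = first + ["Here is a summary.", "Make it shorter."]

reused_first = cache.process(first)          # 0, nothing cached yet
reused_follow_up = cache.process(follow_up)  # 1, first message reused
print(cache.messages_processed)              # 3 (it would be 4 with no cache)
```

The key covers everything from the start of the request. In this sketch, changing even one character of the first message produces a miss.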

Key Benefits and Limitations

[Figure: Claude writes the work done on the prompt "Please summarize this" to the cache, then reads it on the follow-up request.]

Here are the main points to keep in mind about prompt caching:

  • Requests that use cached content are cheaper and faster to execute
  • The initial request writes to the cache
  • Follow-up requests can read from the cache
  • The cache lives for 5 minutes
  • Caching only helps if you repeatedly send the same content (which happens very often)
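
A little arithmetic shows why repetition matters. The multipliers below are illustrative assumptions (a write costing 1.25 times the normal input price, a read costing 0.1 times), not figures from this lesson, so substitute current pricing. Costs are in units of one uncached input token, and every request after the first is assumed to hit the cache.

```python
# Assumption: illustrative prices relative to one uncached input token.
WRITE_MULTIPLIER = 1.25
READ_MULTIPLIER = 0.10


def cost_without_cache(tokens: int, requests: int) -> int:
    # Every request pays full price for the repeated content.
    return tokens * requests


def cost_with_cache(tokens: int, requests: int) -> int:
    # One write on the first request, then one read per follow-up.
    write = tokens * WRITE_MULTIPLIER
    reads = tokens * READ_MULTIPLIER * (requests - 1)
    return round(write + reads)


for n in (1, 2, 10):
    print(n, cost_without_cache(10_000, n), cost_with_cache(10_000, n))
# 1 10000 12500
# 2 20000 13500
# 10 100000 21500
```

Under these assumed prices, caching content that is sent once costs more than not caching it, while a single reuse already makes it cheaper.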

Because the cache has a 5-minute lifespan, it helps most in conversations or workflows that make several requests with overlapping content in a short time. This pattern is common in real applications such as chatbots, document analysis tools, and any system that maintains conversation context.
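
The effect of the 5-minute lifespan can be sketched with a small simulation. `ExpiringCache` is a hypothetical name, the timestamps are made up, and the sketch assumes that each use of a cached entry restarts its 5-minute timer.

```python
TTL_SECONDS = 5 * 60  # the 5-minute lifespan


class ExpiringCache:
    """Hypothetical cache that tracks only when each entry expires."""

    def __init__(self) -> None:
        self.expires_at: dict[str, float] = {}

    def request(self, prompt: str, now: float) -> str:
        # A hit requires an entry that exists and has not yet expired.
        hit = now < self.expires_at.get(prompt, float("-inf"))
        # Assumption: both writes and reads restart the timer.
        self.expires_at[prompt] = now + TTL_SECONDS
        return "read" if hit else "write"


cache = ExpiringCache()
request_times = [0, 120, 360, 900]  # seconds since the first request
results = [cache.request("Please summarize this", t) for t in request_times]
print(results)  # ['write', 'read', 'read', 'write']
```

The last request arrives 9 minutes after the one before it, so the entry has expired and the work is written again.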

Prompt caching is valuable because many AI applications send the same content again and again. System prompts, conversation history, and large documents under analysis often appear in several requests within a session.