Prompt engineering means taking a prompt you've written and refining it until it produces more reliable, higher-quality outputs. You write an initial prompt, evaluate its performance, and then apply engineering techniques one at a time to improve it.

[Figure: Prompt evaluation (automated testing of prompts) leads to prompt engineering practices such as structuring with XML tags.]

The Iterative Improvement Process

The approach follows a five-step cycle: set a goal, write an initial prompt, evaluate it, apply a prompt engineering technique, then re-evaluate to check that performance improved. You repeat the last two steps as you refine your prompt.

[Figure: The five prompt engineering steps, with the last two repeating, and a note to use the improved eval pipeline in 001_prompting.ipynb.]
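
The cycle can be sketched as a short loop. This is a minimal illustration rather than the notebook's code: improve, toy_evaluate, and the three techniques are hypothetical, and the keyword count stands in for a real model-graded evaluation.

```python
from typing import Callable


def improve(
    prompt: str,
    techniques: list[Callable[[str], str]],
    evaluate: Callable[[str], float],
) -> tuple[str, float]:
    """Hypothetical helper: apply techniques one at a time, keeping only gains."""
    best_prompt, best_score = prompt, evaluate(prompt)  # baseline score
    for technique in techniques:
        candidate = technique(best_prompt)  # apply one technique
        score = evaluate(candidate)  # re-evaluate
        if score > best_score:  # keep the change only if the score went up
            best_prompt, best_score = candidate, score
    return best_prompt, best_score


def toy_evaluate(prompt: str) -> float:
    """Assumption: a keyword count standing in for a real evaluation run."""
    keywords = ("calorie", "macronutrient", "timing")
    return float(sum(word in prompt.lower() for word in keywords))


techniques = [
    lambda p: p + " Include the daily calorie total.",
    lambda p: p + " Be friendly.",  # adds no keyword, so it is discarded
    lambda p: p + " Give a macronutrient breakdown and meal timing.",
]

best, score = improve("What should this person eat?", techniques, toy_evaluate)
print(score)  # 3.0
```

Changing one thing per iteration lets you attribute a score change to a specific technique.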

For this tutorial series, we'll work on a practical example: creating a prompt that generates one-day meal plans for athletes based on their height, weight, physical goals, and dietary restrictions.

Setting Up the Evaluation Pipeline

The evaluation uses an improved version of the pipeline from previous modules, wrapped in a PromptEvaluator class that handles dataset generation and model grading. The class supports concurrency to speed up the evaluation process:

```python
evaluator = PromptEvaluator(max_concurrent_tasks=5)
```

This example allows 5 concurrent tasks, but start with a lower value (like 3) to avoid rate limit errors, then raise it as your API quota allows.
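
To see what a concurrency cap does, here is one way to limit in-flight requests with a thread pool. The names run_all and fake_api_call are hypothetical.

```python
import threading
import time
from concurrent.futures import ThreadPoolExecutor


def run_all(task, cases, max_concurrent_tasks=3):
    """Hypothetical helper: run task on every case, a limited number at a time."""
    with ThreadPoolExecutor(max_workers=max_concurrent_tasks) as pool:
        # map returns results in the same order as the input cases
        return list(pool.map(task, cases))


lock = threading.Lock()
stats = {"active": 0, "peak": 0}


def fake_api_call(case):
    """A short sleep standing in for a real API request."""
    with lock:
        stats["active"] += 1
        stats["peak"] = max(stats["peak"], stats["active"])
    time.sleep(0.01)
    with lock:
        stats["active"] -= 1
    return f"response {case}"


responses = run_all(fake_api_call, range(10), max_concurrent_tasks=3)
print(stats["peak"] <= 3)  # True
```

A higher cap finishes sooner but sends more requests at once, which makes rate limit errors more likely.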

Generating Test Data

The generate_dataset method creates test cases for your prompt. You need to specify:

  • A task description explaining what your prompt should do
  • A specification of the inputs your prompt requires
  • The number of test cases to generate

For the meal planning example:

```python
dataset = evaluator.generate_dataset(
    # What the prompt should do
    task_description="Write a compact, concise 1 day meal plan for a single athlete",
    # Each input the prompt requires, with a short description
    prompt_inputs_spec={
        "height": "Athlete's height in cm",
        "weight": "Athlete's weight in kg",
        "goal": "Goal of the athlete",
        "restrictions": "Dietary restrictions of the athlete",
    },
    # How many test cases to generate
    num_cases=3,
)
```
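
Before evaluating, it can help to confirm that every generated case supplies every input in the spec. The sketch below checks the inputs of each case, the same keys that run_prompt reads; the sample values and find_missing_inputs are hypothetical.

```python
import json

spec = {
    "height": "Athlete's height in cm",
    "weight": "Athlete's weight in kg",
    "goal": "Goal of the athlete",
    "restrictions": "Dietary restrictions of the athlete",
}

# Made-up inputs for two cases; the second omits one input
raw = """[
  {"height": "180", "weight": "75",
   "goal": "Build muscle", "restrictions": "Vegetarian"},
  {"height": "165", "weight": "60", "goal": "Run a marathon"}
]"""


def find_missing_inputs(cases, spec):
    """Hypothetical helper: map case index to the spec keys that case lacks."""
    problems = {}
    for index, case in enumerate(cases):
        missing = [key for key in spec if key not in case]
        if missing:
            problems[index] = missing
    return problems


problems = find_missing_inputs(json.loads(raw), spec)
print(problems)  # {1: ['restrictions']}
```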

Writing Your Initial Prompt

Start with a simple, naive prompt to establish a baseline. The run_prompt function receives the test case inputs and should return the model's response:

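```python
def run_prompt(prompt_inputs):
    # Fill the test case's inputs into a deliberately vague baseline prompt
    prompt = f"""
    What should this person eat?

    - Height: {prompt_inputs["height"]}
    - Weight: {prompt_inputs["weight"]}
    - Goal: {prompt_inputs["goal"]}
    - Dietary restrictions: {prompt_inputs["restrictions"]}
    """

    # add_user_message and chat are assumed to be defined elsewhere in the notebook
    messages = []
    add_user_message(messages, prompt)
    return chat(messages)
```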
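
The helpers add_user_message and chat aren't defined in this lesson. To inspect exactly what text run_prompt sends without calling the API, you could swap in stand-ins like these. The sample athlete is made up, and this chat only echoes the prompt back.

```python
def add_user_message(messages, text):
    """Append a user turn to the message list."""
    messages.append({"role": "user", "content": [{"text": text}]})


def chat(messages):
    """Offline stub: echo the last message instead of calling a model."""
    return messages[-1]["content"][0]["text"]


def run_prompt(prompt_inputs):
    prompt = f"""
    What should this person eat?

    - Height: {prompt_inputs["height"]}
    - Weight: {prompt_inputs["weight"]}
    - Goal: {prompt_inputs["goal"]}
    - Dietary restrictions: {prompt_inputs["restrictions"]}
    """
    messages = []
    add_user_message(messages, prompt)
    return chat(messages)


# Hypothetical athlete used only for illustration
sample = {
    "height": "180",
    "weight": "75",
    "goal": "Build muscle",
    "restrictions": "Vegetarian",
}
rendered = run_prompt(sample)
print(rendered)
```

Reading the rendered text makes the baseline's gaps easy to spot: it never mentions a one-day plan, units, or an output format.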

Running the Evaluation

The evaluation runs your prompt on each test case and uses model grading to score the output against the expected criteria. You can add extra criteria to guide the grading:

```python
results = evaluator.run_evaluation(
    run_prompt_function=run_prompt,
    dataset_file="dataset.json",  # assumed to hold the generated test cases
    extra_criteria="""
    The output should include:
    - Daily caloric total
    - Macronutrient breakdown
    - Meals with exact foods, portions, and timing
    """,
)
```
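
As a rough picture of how extra criteria can steer a model grader, this sketch adds them to a grading prompt and parses a score from the reply. The prompt wording, the JSON reply format, the lower bound of 1, and both function names are assumptions, not the internals of PromptEvaluator.

```python
import json


def build_grading_prompt(task, output, extra_criteria=""):
    """Hypothetical helper: assemble the text sent to the grading model."""
    parts = [
        "Grade the output below from 1 to 10.",
        f"<task>{task}</task>",
        f"<output>{output}</output>",
    ]
    if extra_criteria.strip():  # include the section only when criteria are given
        parts.append(f"<criteria>{extra_criteria.strip()}</criteria>")
    parts.append('Reply with JSON only: {"reasoning": "...", "score": <1-10>}')
    return "\n".join(parts)


def parse_grade(reply):
    """Hypothetical helper: read the score and reasoning, rejecting bad scores."""
    grade = json.loads(reply)
    score = int(grade["score"])
    if not 1 <= score <= 10:
        raise ValueError(f"score out of range: {score}")
    return score, grade["reasoning"]


grading_prompt = build_grading_prompt(
    task="Write a compact, concise 1 day meal plan for a single athlete",
    output="Eat more protein.",
    extra_criteria="The output should include a daily caloric total.",
)

# Assumption: a made-up grader reply in the requested format
reply = '{"reasoning": "No caloric total.", "score": 2}'
print(parse_grade(reply))  # (2, 'No caloric total.')
```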

Analyzing Results

The evaluation generates an output.html file that you can open in your browser. This report shows detailed results for each test case, including scores, reasoning, and the actual output generated by your prompt.

[Figure: Prompt Evaluation Report showing 50 test cases, an average score of 2.3 out of 10, and a 0.0% pass rate, followed by one row per test case.]

Don't be discouraged by low initial scores; they're expected! The initial prompt in this example scored only 2.3 out of 10, which gives you a clear baseline to improve on.
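
The report's average score and pass rate can be computed from per-case scores roughly as follows. The passing threshold of 7, the summarize function, and the scores are hypothetical; this lesson doesn't state which threshold the report uses.

```python
from statistics import mean


def summarize(scores, pass_threshold=7):
    """Hypothetical helper. Assumption: a score of 7 or more counts as a pass."""
    passed = sum(score >= pass_threshold for score in scores)
    return {
        "cases": len(scores),
        "average": round(mean(scores), 1),
        "pass_rate": round(100 * passed / len(scores), 1),  # percent
    }


# Made-up scores for illustration, not results from this lesson
summary = summarize([2, 8, 5, 7])
print(summary)  # {'cases': 4, 'average': 5.5, 'pass_rate': 50.0}
```

Tracking both numbers is useful because the average can rise while few or no cases cross the passing threshold.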

What's Next

With your baseline established, you can systematically apply prompt engineering techniques: being more specific, adding output formatting requirements, using structured prompts, and providing multi-shot examples. Re-run the evaluation after each change; a technique that helps should raise your score, giving you measurable progress toward your goal.
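
As a preview, here is one possible revision of the baseline prompt that combines a specific instruction, format requirements, XML tags, and optional examples. The wording, tag names, build_prompt, and sample values are assumptions, and whether this version scores higher is something only the evaluation can tell you.

```python
def build_prompt(prompt_inputs, examples=()):
    """Hypothetical revision of the baseline prompt."""
    lines = [
        # Specific instruction in place of an open-ended question
        "Write a compact, concise 1 day meal plan for a single athlete.",
        # XML tags separate the data from the instructions
        "<athlete>",
        f"- Height: {prompt_inputs['height']} cm",
        f"- Weight: {prompt_inputs['weight']} kg",
        f"- Goal: {prompt_inputs['goal']}",
        f"- Dietary restrictions: {prompt_inputs['restrictions']}",
        "</athlete>",
        # Output requirements that mirror the grading criteria
        "<requirements>",
        "- Daily caloric total",
        "- Macronutrient breakdown",
        "- Meals with exact foods, portions, and timing",
        "</requirements>",
    ]
    # Multi-shot: one tagged block per (input, ideal output) pair
    for sample_input, ideal_output in examples:
        lines += [
            "<example>",
            f"<input>{sample_input}</input>",
            f"<ideal_output>{ideal_output}</ideal_output>",
            "</example>",
        ]
    return "\n".join(lines)


# Hypothetical athlete; replace the placeholder pairs with real examples
athlete = {
    "height": "180",
    "weight": "75",
    "goal": "Build muscle",
    "restrictions": "Vegetarian",
}
prompt = build_prompt(athlete, [("input A", "plan A"), ("input B", "plan B")])
print(prompt)
```

In practice you would introduce these changes one at a time and evaluate after each.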