When working with Claude, writing a good prompt is just the beginning. To build reliable AI applications, you need to understand two critical concepts: prompt engineering and prompt evaluation. Prompt engineering gives you techniques for crafting better prompts, while prompt evaluation helps you measure how well those prompts actually work.

[Figure: Improving and evaluating prompts. Side-by-side definitions of prompt engineering and prompt evaluation, described below.]

Prompt Engineering vs Prompt Evaluation

Prompt engineering is your toolkit for writing and improving prompts. It's a set of best practices that help Claude understand exactly what you're asking for and how you want it to respond. Think of it as the craft of prompt writing: techniques like multishot prompting (including example inputs and outputs in the prompt), structuring with XML tags, and many other approaches we'll explore.
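
To make those two techniques concrete, here is a minimal sketch that combines multishot examples with XML tags in a single prompt string. The sentiment task, the example reviews, the tag names, and the build_prompt helper are all assumptions made up for illustration, not a required format.

```python
# Hypothetical multishot examples: (input, desired output) pairs.
EXAMPLES = [
    ("The battery lasts all day.", "positive"),
    ("It stopped working after a week.", "negative"),
]


def build_prompt(review: str) -> str:
    """Hypothetical helper: wrap the examples and the new input in XML tags."""
    # The tag names are arbitrary; they only mark where each part begins and ends.
    shots = "\n".join(
        f"<example>\n<review>{text}</review>\n<label>{label}</label>\n</example>"
        for text, label in EXAMPLES
    )
    return (
        "Classify the sentiment of the review as positive or negative. "
        "Reply with the label only.\n\n"
        f"<examples>\n{shots}\n</examples>\n\n"
        f"<review>{review}</review>"
    )


prompt = build_prompt("Setup took two minutes and it just works.")
print(prompt)
```

The tags keep the instructions, the examples, and the user's input visibly separate, while the examples show the response format you're after.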

Prompt evaluation, on the other hand, is about measurement. It's automated testing that gives you objective metrics on whether your prompts are actually effective. Instead of guessing whether your prompt works well, you can use evaluation to:

  • Test against expected answers
  • Compare different versions of the same prompt
  • Review outputs for errors
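
All three activities can be sketched in a few lines. This example assumes exact-match grading and uses hand-written placeholder outputs instead of real model responses; the test cases, the version names, and the evaluate helper are hypothetical.

```python
# Hypothetical test cases: (question, expected answer).
CASES = [("2 + 2", "4"), ("10 / 4", "2.5"), ("3 * 7", "21")]

# Placeholder outputs written by hand for illustration, not real model responses.
OUTPUTS = {
    "v1": {"2 + 2": "The answer is 4", "10 / 4": "2.5", "3 * 7": "21"},
    "v2": {"2 + 2": "4", "10 / 4": "2.5", "3 * 7": "21"},
}


def evaluate(outputs: dict) -> tuple:
    """Test against expected answers; return the pass rate and the failures."""
    failures = [
        (question, expected, outputs[question])
        for question, expected in CASES
        if outputs[question].strip() != expected
    ]
    return (len(CASES) - len(failures)) / len(CASES), failures


results = {version: evaluate(out) for version, out in OUTPUTS.items()}

for version, (score, failures) in results.items():
    # Compare versions by their score.
    print(f"{version}: {score:.2f}")
    # Review each failing output by hand.
    for question, expected, actual in failures:
        print(f"  {question!r}: expected {expected!r}, got {actual!r}")
```

Exact matching is only the simplest possible grader. Notice that v1 fails because of formatting rather than arithmetic, which is the kind of detail you only spot by reviewing the outputs.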

The Three Paths After Writing a Prompt

Once you've drafted a prompt, you typically face three options for what to do next:

[Figure: Diagram branching from drafting a prompt into the three options and their tradeoffs, described below.]

Option 1: Test the prompt once and decide it's good enough. This carries a significant risk of breaking in production when users provide unexpected inputs.

Option 2: Test the prompt a few times and tweak it to handle a corner case or two. While better than option 1, this approach still leaves you vulnerable because users will often provide inputs you haven't considered.

Option 3: Run the prompt through an evaluation pipeline to score it, then iterate on the prompt based on objective data. This requires more work and cost upfront, but gives you much more confidence in your prompt's reliability.
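
The gap between option 1 and option 3 is easier to see in code. This is a toy sketch: fake_model is a hypothetical stand-in with hard-coded behavior (not how Claude actually responds), and the order-number task, dataset, and prompt templates are assumptions.

```python
import re


def fake_model(prompt: str) -> str:
    """Hypothetical stand-in for a real model call, with hard-coded behavior."""
    instructions, _, message = prompt.partition("Message:")
    match = re.search(r"\d+", message)
    if match:
        return match.group()
    # With no number to extract, the reply depends on the instructions.
    return "NONE" if "NONE" in instructions else "Sorry, I couldn't find one."


# Hypothetical dataset: (user message, expected output), including odd inputs.
DATASET = [
    ("Where is order 1042?", "1042"),
    ("order 77 is late", "77"),
    ("Hi, I have a question.", "NONE"),
    ("", "NONE"),
]


def score(template: str, dataset: list) -> float:
    """Run every case through the prompt and return the exact-match pass rate."""
    passed = sum(
        fake_model(template.format(message=message)) == expected
        for message, expected in dataset
    )
    return passed / len(dataset)


draft = "Extract the order number.\nMessage: {message}"
revised = "Extract the order number. Reply NONE if there isn't one.\nMessage: {message}"

one_off = score(draft, DATASET[:1])      # Option 1: a single test passes (1.0)
draft_score = score(draft, DATASET)      # Option 3: the full dataset scores 0.5
revised_score = score(revised, DATASET)  # After one iteration: 1.0
print(one_off, draft_score, revised_score)
```

The one-off test looks perfect, but the full dataset exposes the missing instruction and then confirms that the revision fixed it.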

Why Most Engineers Fall Into Testing Traps

Options 1 and 2 are traps that most engineers fall into, myself included. It's easy to write a prompt for a serious application and not test it thoroughly enough. We tend to test with inputs that seem obvious to us, but real users will interact with our prompts in ways we never anticipated.

The solution is to embrace option 3: systematic evaluation. By running your prompts through proper evaluation pipelines, you get objective scores that tell you how well your prompt performs across a wide range of scenarios. This data-driven approach lets you iterate confidently and catch issues before they reach production.
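
One possible way to catch issues before production is to score each scenario separately and block a release when any of them falls short. In this sketch, the scenario names, the pass/fail results, and the 0.8 threshold are made-up assumptions, not recommended values.

```python
from collections import defaultdict

# Hypothetical graded results: (scenario, whether the output passed).
RESULTS = [
    ("typical", True), ("typical", True), ("typical", True), ("typical", True),
    ("typos", True), ("typos", True),
    ("other_language", True), ("other_language", False),
]
THRESHOLD = 0.8  # Assumed minimum pass rate; choose one that fits your application.

# Group the results by scenario.
by_scenario = defaultdict(list)
for scenario, passed in RESULTS:
    by_scenario[scenario].append(passed)

overall = sum(passed for _, passed in RESULTS) / len(RESULTS)
rates = {name: sum(runs) / len(runs) for name, runs in by_scenario.items()}

# Hold the release if any single scenario is below the threshold.
weak = [name for name, rate in rates.items() if rate < THRESHOLD]
ready_to_ship = not weak

print(overall)        # 0.875
print(weak)           # ['other_language']
print(ready_to_ship)  # False
```

Here the overall score clears the threshold, yet one scenario does not. Breaking scores down by scenario keeps a healthy average from hiding a weak spot.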

Learning evaluation first gives you a baseline for measuring improvement as you apply prompt engineering techniques. Once you can reliably measure prompt effectiveness, you can experiment with different approaches and decide which ones work better based on evidence rather than intuition.
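
As a rough sketch of measuring an improvement, you can run the old and new prompts on the same cases and compare them case by case. The case IDs, the pass/fail values, and the compare helper here are hypothetical placeholders.

```python
# Hypothetical pass/fail results for two prompts on the same test cases.
baseline = {"c1": True, "c2": False, "c3": False, "c4": True, "c5": False}
candidate = {"c1": True, "c2": True, "c3": True, "c4": False, "c5": False}


def compare(old: dict, new: dict) -> dict:
    """Hypothetical helper: report the change in pass rate and which cases flipped."""
    return {
        "delta": (sum(new.values()) - sum(old.values())) / len(old),
        "fixed": [case for case in old if new[case] and not old[case]],
        "regressed": [case for case in old if old[case] and not new[case]],
    }


report = compare(baseline, candidate)
print(report)  # {'delta': 0.2, 'fixed': ['c2', 'c3'], 'regressed': ['c4']}
```

The candidate scores higher overall but also breaks a case that used to pass, which a single score would not reveal. With a dataset this small, a difference of one or two cases may just be noise, so larger datasets give more trustworthy comparisons.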