The final step in building our MCP client is adding prompt support. This lets us list the prompts the server offers and retrieve a specific prompt with our argument values interpolated into it.

Implementing List Prompts

The list_prompts method is straightforward. We call list_prompts on the session and return the prompts field of the result:

```python
from mcp import types

async def list_prompts(self) -> list[types.Prompt]:
    # Ask the server for its prompts and unwrap the list from the result
    result = await self.session().list_prompts()
    return result.prompts
```
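
To see how this method might be used without starting a real server, here is a minimal sketch that turns the returned prompts into menu entries. The Prompt, ListPromptsResult, FakeSession, DemoClient, and slash_menu names are hypothetical stand-ins written for this example, and they model only the name and description fields.

```python
import asyncio
from dataclasses import dataclass


@dataclass
class Prompt:
    # Hypothetical stand-in for types.Prompt (only two fields modeled)
    name: str
    description: str


@dataclass
class ListPromptsResult:
    # Hypothetical stand-in for the object the session returns
    prompts: list[Prompt]


class FakeSession:
    # Hypothetical session that returns one canned prompt
    async def list_prompts(self) -> ListPromptsResult:
        return ListPromptsResult(
            prompts=[Prompt("format", "Rewrites a document in Markdown")]
        )


class DemoClient:
    # Hypothetical client wrapping the list_prompts method from this lesson
    def __init__(self, session: FakeSession) -> None:
        self._session = session

    def session(self) -> FakeSession:
        return self._session

    async def list_prompts(self) -> list[Prompt]:
        result = await self.session().list_prompts()
        return result.prompts


async def slash_menu(client: DemoClient) -> list[str]:
    # Build one "/name: description" entry per prompt
    prompts = await client.list_prompts()
    return [f"/{p.name}: {p.description}" for p in prompts]


menu = asyncio.run(slash_menu(DemoClient(FakeSession())))
print(menu)  # ['/format: Rewrites a document in Markdown']
```

Unwrapping the result inside list_prompts means callers such as slash_menu work with a plain list and never touch the session directly.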

Getting Individual Prompts

The get_prompt method is more interesting because it carries the arguments used for interpolation. When we request a specific prompt, the client sends its name and a dictionary of arguments, and the server passes those arguments to the prompt function. For example, if our server has a "format" prompt that expects a doc_id parameter, the value we send is interpolated into the prompt text on the server.

```python
async def get_prompt(self, prompt_name: str, args: dict[str, str]):
    # The server fills in the prompt using args and returns its messages
    result = await self.session().get_prompt(prompt_name, args)
    return result.messages
```

The method returns a list of messages, each with a role and content, that together form a conversation we can send to Claude.
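
The returned messages are objects, so a client will typically map them to role/content dictionaries before sending them on. The sketch below shows one way to do that, assuming text-only content. The TextContent and PromptMessage classes are simplified stand-ins for the SDK types, and to_claude_messages and the "doc-1" ID are hypothetical.

```python
from dataclasses import dataclass


@dataclass
class TextContent:
    # Simplified stand-in for a text content block
    text: str
    type: str = "text"


@dataclass
class PromptMessage:
    # Simplified stand-in for one message returned by get_prompt
    role: str  # "user" or "assistant"
    content: TextContent


def to_claude_messages(messages: list[PromptMessage]) -> list[dict]:
    """Hypothetical helper: convert prompt messages to role/content dicts."""
    converted = []
    for message in messages:
        # Assumption: only text content is supported in this sketch
        if message.content.type != "text":
            raise ValueError(f"unsupported content type: {message.content.type}")
        converted.append({"role": message.role, "content": [{"text": message.content.text}]})
    return converted


# "doc-1" is a hypothetical document ID
prompt_messages = [PromptMessage("user", TextContent("Reformat doc-1 as Markdown."))]
claude_messages = to_claude_messages(prompt_messages)
print(claude_messages)  # [{'role': 'user', 'content': [{'text': 'Reformat doc-1 as Markdown.'}]}]
```

Raising an error on non-text content keeps the client from silently dropping part of a prompt.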

Testing Prompts in Action

When you run the client and type a forward slash, the available prompts appear as commands. Selecting a prompt like "format" asks you to choose one of the available documents. Then:

  • The client retrieves the prompt with the document ID interpolated
  • The client sends it to Claude as a user message
  • Claude receives both the instructions and the document ID
  • Claude uses the available tools to fetch the document content
  • Claude responds with the reformatted result
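
The client's half of these steps can be sketched as follows, assuming commands take the form "/name doc_id". The parse_command, run_command, fake_get_prompt, and fake_claude names and the "doc-1" ID are hypothetical. The fake_claude function only echoes its input, standing in for the real model call and its tool use.

```python
import asyncio
from typing import Awaitable, Callable

Message = dict[str, str]


def parse_command(line: str) -> tuple[str, dict[str, str]]:
    # Assumption: input looks like "/format doc-1"
    if not line.startswith("/"):
        raise ValueError("commands start with a forward slash")
    name, _, doc_id = line[1:].partition(" ")
    return name, {"doc_id": doc_id.strip()}


async def run_command(
    line: str,
    get_prompt: Callable[[str, dict[str, str]], Awaitable[list[Message]]],
    ask_claude: Callable[[list[Message]], Awaitable[str]],
) -> str:
    name, args = parse_command(line)
    # Fetch the prompt with the document ID already interpolated
    messages = await get_prompt(name, args)
    # Hand the messages to the model and return its reply
    return await ask_claude(messages)


async def fake_get_prompt(name: str, args: dict[str, str]) -> list[Message]:
    # Hypothetical server response
    return [{"role": "user", "content": f"{name} {args['doc_id']} as Markdown"}]


async def fake_claude(messages: list[Message]) -> str:
    # Hypothetical model: echoes the last message instead of calling tools
    return f"received: {messages[-1]['content']}"


reply = asyncio.run(run_command("/format doc-1", fake_get_prompt, fake_claude))
print(reply)  # received: format doc-1 as Markdown
```

Note that the client sends only the document ID, not the document itself; fetching the content is left to Claude's tool calls.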

Figure: Typing a forward slash in the client lists "/format", which rewrites the contents of the document in Markdown format.

How Prompts Work

A prompt defines a set of user and assistant messages that the client can use. Prompts should be high quality, well tested, and relevant to the overall purpose of your MCP server.
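
As an illustration of a prompt that uses both roles, the sketch below places a worked example exchange before the real request. The format_with_example function, its wording, and the "doc-1" ID are hypothetical, and plain dictionaries stand in for the SDK's message types.

```python
def format_with_example(doc_id: str) -> list[dict[str, str]]:
    """Hypothetical prompt mixing user and assistant messages."""
    return [
        # An example exchange that demonstrates the desired output style
        {"role": "user", "content": "Rewrite in Markdown: Title. First point."},
        {"role": "assistant", "content": "# Title\n\n- First point"},
        # The real request, with the argument interpolated
        {"role": "user", "content": f"Now rewrite document {doc_id} in Markdown."},
    ]


messages = format_with_example("doc-1")  # "doc-1" is a hypothetical ID
roles = [m["role"] for m in messages]
print(roles)  # ['user', 'assistant', 'user']
```

Because the prompt is an ordinary function, its structure can be checked with simple assertions before you evaluate the quality of Claude's responses.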

Figure: MCP server code in which @mcp.prompt registers the format_document function as a prompt named "format" that rewrites a document in Markdown.

The workflow is:

  1. Write and evaluate a prompt relevant to your MCP server's purpose
  2. Define the prompt inside your MCP server using the @mcp.prompt decorator
  3. Your client can request that prompt at any time
  4. When requesting the prompt, provide arguments that get passed as keyword arguments to the prompt function
  5. The function uses those arguments to customize the prompt content
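
Steps 2 through 5 can be sketched with a toy registry that mimics the idea behind @mcp.prompt. PromptRegistry is a hypothetical teaching aid, not the SDK's implementation, and the prompt wording and "doc-1" ID are assumptions.

```python
from typing import Callable

Message = dict[str, str]
PromptFn = Callable[..., list[Message]]


class PromptRegistry:
    """Hypothetical stand-in for the server's prompt handling."""

    def __init__(self) -> None:
        self._prompts: dict[str, PromptFn] = {}

    def prompt(self, name: str) -> Callable[[PromptFn], PromptFn]:
        # Step 2: the decorator records the function under a name
        def register(fn: PromptFn) -> PromptFn:
            self._prompts[name] = fn
            return fn

        return register

    def get_prompt(self, name: str, args: dict[str, str]) -> list[Message]:
        # Step 4: the argument dict is unpacked into keyword arguments
        return self._prompts[name](**args)


registry = PromptRegistry()


@registry.prompt(name="format")
def format_document(doc_id: str) -> list[Message]:
    # Step 5: the argument customizes the prompt text (wording is assumed)
    text = f"Rewrite the document with ID {doc_id} in Markdown format."
    return [{"role": "user", "content": text}]


# Step 3: request the prompt by name ("doc-1" is a hypothetical ID)
messages = registry.get_prompt("format", {"doc_id": "doc-1"})
print(messages[0]["content"])  # Rewrite the document with ID doc-1 in Markdown format.
```

Since the arguments are unpacked as keywords, the keys the client sends must match the prompt function's parameter names. In this sketch, sending "id" instead of "doc_id" raises a TypeError.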

The result is a set of reusable, parameterized prompts: you write and test each prompt once on the server, and any client that connects can request it with its own arguments.