Providing examples in your prompts is one of the most effective prompt engineering techniques you'll use. You give Claude sample input/output pairs to guide its responses. With a single example, this is called "one-shot" prompting; with several, it's called "multi-shot" prompting.

How Examples Work

Let's look at a sentiment analysis example. Say you want Claude to categorize a tweet as positive or negative.

The challenge here is sarcasm. A tweet like "Yeah, sure, that was the best movie I've seen since 'Plan 9 from Outer Space'" appears positive on the surface, but it's actually sarcastic and negative (Plan 9 from Outer Space is famously terrible).
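
As a baseline, here is a minimal sketch of what this task might look like with no examples at all. The function name, the instruction wording, and the <input_tweet> tag are illustrative assumptions.

```python
def build_zero_shot_prompt(tweet: str) -> str:
    """Build a classification prompt that contains no examples."""
    # Assumption: the wording and the <input_tweet> tag are hypothetical choices.
    return (
        "Categorize the sentiment of the tweet below as Positive or Negative.\n\n"
        f"<input_tweet>\n{tweet}\n</input_tweet>"
    )


# The sarcastic tweet: its surface wording ("best movie") reads as positive.
tweet = "Yeah, sure, that was the best movie I've seen since 'Plan 9 from Outer Space'"
prompt = build_zero_shot_prompt(tweet)
print(prompt)
```

Nothing in this prompt says how to treat sarcasm or what the answer should look like, so both decisions are left to the model.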

Adding Examples to Your Prompt

To handle this, you can add examples that show Claude exactly how to respond.

The key elements are:

  • Clear introduction: "Here is an example input with an ideal response"
  • XML tags for structure: <sample_input> and <ideal_output>
  • Concrete examples that demonstrate the desired behavior
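
One way these three elements could fit together is sketched here as a one-shot prompt. The introduction line and the <sample_input> and <ideal_output> tags come from the list; the function name, the task wording, the <input_tweet> tag, and both tweets are illustrative assumptions.

```python
def build_one_shot_prompt(tweet: str, sample_input: str, ideal_output: str) -> str:
    """Build a prompt that includes exactly one input/output example."""
    return (
        # Assumption: task wording and <input_tweet> tag are hypothetical.
        "Categorize the sentiment of the tweet below as Positive or Negative.\n\n"
        f"<input_tweet>\n{tweet}\n</input_tweet>\n\n"
        # Clear introduction, so the example isn't mistaken for the real input.
        "Here is an example input with an ideal response:\n"
        # XML tags mark where the example's input and output begin and end.
        f"<sample_input>\n{sample_input}\n</sample_input>\n"
        f"<ideal_output>\n{ideal_output}\n</ideal_output>"
    )


# Both tweets are made up for illustration.
prompt = build_one_shot_prompt(
    tweet="The new update broke everything on my phone.",
    sample_input="Great game tonight, what a comeback!",
    ideal_output="Positive",
)
print(prompt)
```

Note that the ideal output is a single word. The example demonstrates the response format as well as the label.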

Handling Corner Cases

For tricky scenarios like sarcasm, you can provide multiple examples (multi-shot prompting). Add context to highlight what Claude should watch for:

Be especially careful with tweets that contain sarcasm.
For example:
<sample_input>
Oh yeah, I really needed a flight delay tonight! Excellent!
</sample_input>
<ideal_output>
Negative
</ideal_output>
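
A minimal sketch of a multi-shot prompt might pair each example with its own short note, so the sarcasm warning sits directly above the sarcastic tweet. The warning and the flight-delay example come from the text; the helper names, the task wording, the <input_tweet> tag, and the other tweets are illustrative assumptions.

```python
def format_example(sample_input: str, ideal_output: str) -> str:
    """Wrap one input/output pair in XML tags."""
    return (
        f"<sample_input>\n{sample_input}\n</sample_input>\n"
        f"<ideal_output>\n{ideal_output}\n</ideal_output>"
    )


def build_multi_shot_prompt(tweet: str, examples: list) -> str:
    """Build a prompt from (note, sample_input, ideal_output) tuples."""
    # Assumption: task wording and <input_tweet> tag are hypothetical.
    parts = [
        "Categorize the sentiment of the tweet below as Positive or Negative.",
        f"<input_tweet>\n{tweet}\n</input_tweet>",
    ]
    for note, sample_input, ideal_output in examples:
        # Place each note immediately before the example it introduces.
        parts.append(f"{note}\n{format_example(sample_input, ideal_output)}")
    return "\n\n".join(parts)


examples = [
    # A straightforward case (made up for illustration).
    (
        "Here is an example input with an ideal response:",
        "Great game tonight, what a comeback!",
        "Positive",
    ),
    # The corner case: positive words, negative meaning.
    (
        "Be especially careful with tweets that contain sarcasm.\nFor example:",
        "Oh yeah, I really needed a flight delay tonight! Excellent!",
        "Negative",
    ),
]

prompt = build_multi_shot_prompt("Wonderful, another Monday meeting.", examples)
print(prompt)
```

Including one ordinary example alongside the sarcastic one means both labels appear in the prompt, rather than only "Negative".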

When to Use Examples

Examples are particularly useful for:

  • Capturing corner cases that instructions alone might miss
  • Defining complex output formats (like specific JSON structures)
  • Showing Claude exactly what "good" output looks like
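
To illustrate the output-format case, this sketch embeds a JSON object as the ideal output and checks whether a reply has the same keys. The field names ("sentiment" and "sarcastic") and the matches_format helper are hypothetical.

```python
import json

# Assumption: this two-field schema is made up for illustration.
ideal = {"sentiment": "Negative", "sarcastic": True}

# Serializing with json.dumps guarantees the example itself is valid JSON.
example = (
    "<sample_input>\n"
    "Oh yeah, I really needed a flight delay tonight! Excellent!\n"
    "</sample_input>\n"
    f"<ideal_output>\n{json.dumps(ideal, indent=2)}\n</ideal_output>"
)


def matches_format(reply: str) -> bool:
    """Return True if the reply is a JSON object with the example's keys."""
    try:
        data = json.loads(reply)
    except json.JSONDecodeError:
        return False
    return isinstance(data, dict) and data.keys() == ideal.keys()


print(example)
print(matches_format('{"sentiment": "Positive", "sarcastic": false}'))  # True
print(matches_format("Positive"))  # False
```

Generating the example and the check from the same object keeps them from drifting apart when the format changes.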

Finding Good Examples from Evaluations

When running prompt evaluations, look for your highest-scoring outputs in the HTML report. These make excellent examples to include in your prompt.

Find a response that scored well (ideally a 10, otherwise your highest score), then copy both its input and its output into your prompt as an example.
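
If your evaluation results are also available as data, the same selection could be done in code. This sketch assumes each result is a dictionary with "input", "output", and "score" keys; that layout, the best_examples helper, and the placeholder rows are hypothetical.

```python
def best_examples(results: list, count: int = 1) -> list:
    """Return the (input, output) pairs with the highest scores."""
    ranked = sorted(results, key=lambda result: result["score"], reverse=True)
    return [(result["input"], result["output"]) for result in ranked[:count]]


# Assumption: placeholder rows, not real evaluation results.
results = [
    {"input": "input A", "output": "output A", "score": 6},
    {"input": "input B", "output": "output B", "score": 10},
    {"input": "input C", "output": "output C", "score": 8},
]

print(best_examples(results))  # [('input B', 'output B')]
```

It's still worth reading the selected output yourself before using it, since any flaws it contains become part of what you're asking Claude to imitate.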

Adding Context to Examples

You can make examples even more effective by explaining why they're good. After your example output, add a brief explanation, like this one for a prompt that generates meal plans for athletes:

<ideal_output>
[Your example output here]
</ideal_output>

This example meal plan is well-structured, provides detailed information on food choices and quantities, and aligns with the athlete's goals and restrictions.

This helps Claude understand not just what to produce, but why that output is considered ideal.
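
A small helper could make the explanation optional, so only the examples that need one get it. In this sketch the function name and the "[Your example input here]" placeholder are assumptions; the output placeholder and the explanation text come from the meal plan example.

```python
def format_explained_example(
    sample_input: str, ideal_output: str, explanation: str = ""
) -> str:
    """Wrap an example in XML tags and optionally explain why it is good."""
    block = (
        f"<sample_input>\n{sample_input}\n</sample_input>\n"
        f"<ideal_output>\n{ideal_output}\n</ideal_output>"
    )
    if explanation:
        # Keep the explanation outside the tags so it isn't part of the ideal output.
        block += f"\n\n{explanation}"
    return block


example = format_explained_example(
    sample_input="[Your example input here]",  # hypothetical placeholder
    ideal_output="[Your example output here]",
    explanation=(
        "This example meal plan is well-structured, provides detailed information "
        "on food choices and quantities, and aligns with the athlete's goals and "
        "restrictions."
    ),
)
print(example)
```

Placing the explanation after the closing tag signals that it is commentary on the example, not text Claude should reproduce in its own answer.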

Best Practices

  • Use XML tags to clearly structure your examples
  • Be explicit about what you're showing Claude
  • Choose representative examples that cover your most important use cases
  • Include corner cases that might trip up the model
  • Explain why examples are good when it's not obvious

One-shot and multi-shot prompting will quickly become essential tools in your prompt engineering toolkit, especially when you need consistent, well-formatted outputs or want to handle tricky edge cases reliably.