Having explored Claude Code and Computer Use, we can identify the patterns that make agents successful. Both tools solve problems systematically, relying on focused tool usage, awareness of their environment, and iterative execution.

How Agents Work in Practice

When Claude was asked to add a test for a specific corner case, it followed a clear pattern of tool usage. The agent made four distinct tool calls: two to read existing files, one to update a file, and one to run tests. This breakdown shows how much of an agent's work goes into observing its environment rather than changing it.

Claude Code adding a test for document_path_to_markdown, with the user input, tool calls and success criteria labeled.

Three of these calls were purely about gathering information from the environment - understanding the existing codebase before making changes. Only one call actually modified the environment. This pattern of "observe first, then act" appears consistently across both Claude Code and Computer Use.
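
One way to see this split is to label each call in a trace as either observing or acting and count the labels. This is a minimal sketch: the tool names (read_file, update_file, run_tests), their labels, and the call order are assumptions for illustration, not Claude Code's actual tool names.

```python
from collections import Counter

# Assumption: hypothetical tool names, each labeled by its main purpose.
TOOL_KIND = {
    "read_file": "observe",    # returns file contents
    "run_tests": "observe",    # returns feedback on the current code
    "update_file": "act",      # modifies the code
}


def summarize(trace):
    """Count how many calls in a trace observe and how many act."""
    return Counter(TOOL_KIND[name] for name in trace)


# The four calls described above (order assumed).
trace = ["read_file", "read_file", "update_file", "run_tests"]
counts = summarize(trace)
print(counts["observe"], counts["act"])  # 3 1
```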

Computer Use follows the same approach when testing web applications. Each tool call returns a screenshot, giving Claude immediate visual feedback about the current state of the interface. This constant feedback loop lets the agent check the result of its last action and choose its next one accordingly.

Computer Use transcript: tool calls with actions "screenshot", "left_click" and "type", each returning a screenshot.
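
The feedback loop can be sketched with a simulated form. Only the action names "screenshot", "left_click" and "type" come from the transcript; FakeForm and choose_action are hypothetical stand-ins for the real screen and for Claude, and the "screenshot" here is a dictionary rather than an image.

```python
from dataclasses import dataclass


@dataclass
class FakeForm:
    """Hypothetical stand-in for a web page with one text field."""
    focused: bool = False
    text: str = ""

    def execute(self, action, text=""):
        if action == "left_click":
            self.focused = True
        elif action == "type":
            if self.focused:  # typing has no effect until the field has focus
                self.text += text
        elif action != "screenshot":
            raise ValueError(f"unknown action: {action}")
        # Every action returns the current state, like a fresh screenshot.
        return {"focused": self.focused, "text": self.text}


def choose_action(screen, goal):
    """Hypothetical stand-in for Claude: decide from the latest screen only."""
    if screen["text"] == goal:
        return None  # the field already shows the goal text
    if not screen["focused"]:
        return "left_click", ""
    return "type", goal[len(screen["text"]):]


form = FakeForm()
screen = form.execute("screenshot")  # observe before acting
actions = ["screenshot"]
while (step := choose_action(screen, "hello")) is not None:
    action, text = step
    screen = form.execute(action, text)
    actions.append(action)

print(actions)  # ['screenshot', 'left_click', 'type']
```

Because each decision is made from the latest screen rather than from a fixed script, a click that failed to focus the field would simply be retried on the next pass.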

Comparing Agent Approaches

Both Claude Code and Computer Use share several fundamental characteristics that make them effective:

Table comparing Claude Code and Computer Use on six questions, from tool use to cost of an error, described below.

  • Tool-based execution: Both systems use tools extensively and run them in loops until reaching success criteria or hitting an error
  • Environmental context: Rather than relying on detailed prompts or RAG processes, they gather context directly through tool interactions
  • Focused toolsets: Each agent has a small, well-defined set of tools with clear purposes
  • High-value, low-risk tasks: Both tackle complex problems where mistakes are manageable
  • Low error costs: Computer Use has very low error costs, while Claude Code has low but not negligible costs

Key Qualities of Effective Agents

Based on these observations, successful agents share four critical qualities:

Focused Tool Sets Running in Loops

Agents work best with a small number of simple, well-defined tools. They keep calling these tools until they reach an iteration limit, encounter an error, or meet their success criteria. Because each result informs the next call, the agent can correct course and refine its work as it goes.
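
A minimal sketch of such a loop, with its three stopping conditions, might look like this. All names (run_agent, decide, run_tests, fix_bug) are hypothetical, and decide is a scripted stand-in for a call to the model.

```python
def run_agent(decide, tools, is_done, max_iterations=10):
    """Call tools in a loop until success, an error, or the iteration limit."""
    history = []  # (tool name, result) pairs seen so far
    for _ in range(max_iterations):
        name, args = decide(history)
        try:
            result = tools[name](**args)
        except Exception as exc:
            history.append((name, f"error: {exc}"))
            return "error", history
        history.append((name, result))
        if is_done(history):
            return "success", history
    return "iteration_limit", history


# Assumption: a toy environment with one bug and two hypothetical tools.
state = {"has_bug": True}


def run_tests():
    return "fail" if state["has_bug"] else "pass"


def fix_bug():
    state["has_bug"] = False
    return "edited"


def decide(history):
    """Stand-in for the model: fix after a failing test, otherwise run tests."""
    if history and history[-1][1] == "fail":
        return "fix_bug", {}
    return "run_tests", {}


status, history = run_agent(
    decide,
    {"run_tests": run_tests, "fix_bug": fix_bug},
    is_done=lambda h: h[-1] == ("run_tests", "pass"),
)
print(status, len(history))  # success 3
```

The iteration limit is what keeps an agent that never meets its success criteria from running forever.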

Context Is Everything

Claude has no inherent knowledge of your specific environment. It needs tools that let it read the current state of whatever system it's working with. The better those tools expose that state, the better the agent performs.
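
For a coding agent, context-gathering tools could be as simple as listing and reading files. The sketch below assumes a hypothetical ProjectReader class and a throwaway sample project; it is not how Claude Code implements its own tools.

```python
import tempfile
from pathlib import Path


class ProjectReader:
    """Hypothetical read-only tools scoped to one project directory."""

    def __init__(self, root):
        self.root = Path(root).resolve()

    def list_files(self):
        """Return every file under the root as a sorted relative path."""
        return sorted(
            p.relative_to(self.root).as_posix()
            for p in self.root.rglob("*")
            if p.is_file()
        )

    def read_file(self, relative_path):
        """Return a file's text, refusing paths that escape the root."""
        path = (self.root / relative_path).resolve()
        if not path.is_relative_to(self.root):  # requires Python 3.9+
            raise PermissionError(f"outside project: {relative_path}")
        return path.read_text(encoding="utf-8")


# Assumption: a made-up one-file project, created only for this example.
with tempfile.TemporaryDirectory() as tmp:
    (Path(tmp) / "src").mkdir()
    (Path(tmp) / "src" / "app.py").write_text("x = 1\n", encoding="utf-8")
    reader = ProjectReader(tmp)
    files = reader.list_files()
    contents = reader.read_file(files[0])

print(files)  # ['src/app.py']
```

Pairing a listing tool with a reading tool lets the agent discover what exists and then pull in only the files it needs.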

High-Value Tasks with Low Error Costs

Agents excel at complex, knowledge-intensive work where mistakes won't cause major damage. Writing code is a good example: it requires significant expertise, but errors can usually be caught and fixed without catastrophic consequences. Avoid using agents for high-stakes decisions where an error could cause serious economic harm or endanger safety.
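
One rough way to reason about this trade-off is an expected-value check combined with a hard cap on the cost of a single error. This heuristic, the good_agent_task function, and every number below are assumptions made up for illustration, not measured values.

```python
def good_agent_task(value, error_cost, success_rate, max_error_cost):
    """Hypothetical screen for whether a task suits an agent."""
    if error_cost > max_error_cost:
        return False  # high stakes: reject regardless of the upside
    expected_gain = success_rate * value - (1 - success_rate) * error_cost
    return expected_gain > 0


# Assumption: arbitrary units and invented numbers.
write_code = good_agent_task(
    value=100, error_cost=10, success_rate=0.9, max_error_cost=500
)
high_stakes = good_agent_task(
    value=1000, error_cost=5000, success_rate=0.9, max_error_cost=500
)
print(write_code, high_stakes)  # True False
```

The second task has a positive expected gain, but the cap still rejects it because a single failure would be too costly.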

Continuous Evaluation

The only reliable way to build effective agents is through rigorous testing. Define evaluation criteria and continuously test your agent, including its prompts and tool descriptions, against real scenarios. This feedback loop is essential for identifying weaknesses and improving reliability.
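
A minimal evaluation harness might run the agent on each scenario, apply a pass/fail check, and report the pass rate along with the failures. The evaluate function, the scenarios, the tool names, and the canned stub_agent are all hypothetical; in practice the stub would be replaced by your real agent.

```python
def evaluate(agent, scenarios):
    """Run each (task, check) pair and return the pass rate and failed tasks."""
    failures = [task for task, check in scenarios if not check(agent(task))]
    pass_rate = (len(scenarios) - len(failures)) / len(scenarios)
    return pass_rate, failures


def observes_then_verifies(trace):
    """Example criterion: start by reading, finish by running the tests."""
    return bool(trace) and trace[0] == "read_file" and trace[-1] == "run_tests"


def stub_agent(task):
    """Assumption: canned tool traces standing in for a real agent run."""
    traces = {
        "add a test": ["read_file", "update_file", "run_tests"],
        "fix a typo": ["update_file"],
    }
    return traces[task]


scenarios = [
    ("add a test", observes_then_verifies),
    ("fix a typo", observes_then_verifies),
]
pass_rate, failures = evaluate(stub_agent, scenarios)
print(pass_rate, failures)  # 0.5 ['fix a typo']
```

Rerunning the same scenarios after every change shows whether the agent improved or regressed, and the list of failures points to what to investigate next.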

Recap of the four qualities of effective agents described above, ending with testing your prompts and tool descriptions.

These patterns help explain why Claude Code and Computer Use work so well: both are designed around the same principles of effective agent architecture. Keep these four qualities in mind when building your own agents so that they are both powerful and reliable.