Claude Academy
Quiz 6 of 8 · Claude with Amazon Bedrock
Quiz on features of Claude
Duration: 3 min
Course introduction
Overview of Claude Models
Working with the API
Accessing the API
Making a request
Multi-turn conversations
System prompts
Temperature
Streaming
Controlling model output
Structured data
Quiz on working with the API
Prompt evaluations
Prompt evaluation
A typical eval workflow
Generating test datasets
Running the eval
Model-based grading
Code-based grading
Quiz on prompt evaluations
Prompt engineering
Prompt engineering
Being clear and direct
Being specific
Structure with XML tags
Providing examples
Quiz on prompt engineering
Tool use
Introducing tool use
Tool functions
JSON Schema for tools
Handling tool use responses
Running tool functions
Sending tool results
Multi-turn conversations with tools
Adding multiple tools
Batch tool use
Structured data with tools
Flexible tool extraction
The text editor tool
Quiz on tool use
Retrieval Augmented Generation
Introducing Retrieval Augmented Generation
Text chunking strategies
Text embeddings
The full RAG flow
Implementing the RAG flow
BM25 lexical search
A multi-search RAG pipeline
Reranking results
Contextual retrieval
Quiz on Retrieval Augmented Generation
Features of Claude
Extended thinking
Image support
PDF support
Citations
Prompt caching
Rules of prompt caching
Quiz on features of Claude
Model Context Protocol
Introducing MCP
MCP clients
Project setup
Defining tools with MCP
The server inspector
Implementing a client
Defining resources
Accessing resources
Defining prompts
Prompts in the client
MCP review
Quiz on Model Context Protocol
Agents
Claude Code in action
Enhancements with MCP servers
Parallelizing Claude Code
Automated debugging
Computer Use
How Computer Use works
Qualities of agents
Final assessment
Final assessment quiz
Completion badge