Claude Academy
Quiz 7 of 8 · Claude with Amazon Bedrock
Quiz on Model Context Protocol
6 min
Course introduction
Overview of Claude Models
Working with the API
Accessing the API
Making a request
Multi-turn conversations
System prompts
Temperature
Streaming
Controlling model output
Structured data
Quiz on working with the API
Prompt evaluations
Prompt evaluation
A typical eval workflow
Generating test datasets
Running the eval
Model-based grading
Code-based grading
Quiz on prompt evaluations
Prompt engineering
Prompt engineering
Being clear and direct
Being specific
Structure with XML tags
Providing examples
Quiz on prompt engineering
Tool use
Introducing tool use
Tool functions
JSON Schema for tools
Handling tool use responses
Running tool functions
Sending tool results
Multi-turn conversations with tools
Adding multiple tools
Batch tool use
Structured data with tools
Flexible tool extraction
The text editor tool
Quiz on tool use
Retrieval Augmented Generation
Introducing Retrieval Augmented Generation
Text chunking strategies
Text embeddings
The full RAG flow
Implementing the RAG flow
BM25 lexical search
A multi-search RAG pipeline
Reranking results
Contextual retrieval
Quiz on Retrieval Augmented Generation
Features of Claude
Extended thinking
Image support
PDF support
Citations
Prompt caching
Rules of prompt caching
Quiz on features of Claude
Model Context Protocol
Introducing MCP
MCP clients
Project setup
Defining tools with MCP
The server inspector
Implementing a client
Defining resources
Accessing resources
Defining prompts
Prompts in the client
MCP review
Quiz on Model Context Protocol
Agents
Claude Code in action
Enhancements with MCP servers
Parallelizing Claude Code
Automated debugging
Computer Use
How Computer Use works
Qualities of agents
Final assessment
Final assessment quiz