Claude Academy
Quiz 2 of 8 · Claude with Amazon Bedrock
Quiz on prompt evaluations
Quiz 2 · 5 min
Course introduction
Overview of Claude models
Working with the API
Accessing the API
Making a request
Multi-turn conversations
System prompts
Temperature
Streaming
Controlling model output
Structured data
Quiz on working with the API
Prompt evaluations
Prompt evaluation
A typical eval workflow
Generating test datasets
Running the eval
Model-based grading
Code-based grading
Quiz on prompt evaluations
Prompt engineering
Prompt engineering
Being clear and direct
Being specific
Structure with XML tags
Providing examples
Quiz on prompt engineering
Tool use
Introducing tool use
Tool functions
JSON Schema for tools
Handling tool use responses
Running tool functions
Sending tool results
Multi-turn conversations with tools
Adding multiple tools
Batch tool use
Structured data with tools
Flexible tool extraction
The text editor tool
Quiz on tool use
Retrieval Augmented Generation
Introducing Retrieval Augmented Generation
Text chunking strategies
Text embeddings
The full RAG flow
Implementing the RAG flow
BM25 lexical search
A multi-search RAG pipeline
Reranking results
Contextual retrieval
Quiz on Retrieval Augmented Generation
Features of Claude
Extended thinking
Image support
PDF support
Citations
Prompt caching
Rules of prompt caching
Quiz on features of Claude
Model Context Protocol
Introducing MCP
MCP clients
Project setup
Defining tools with MCP
The server inspector
Implementing a client
Defining resources
Accessing resources
Defining prompts
Prompts in the client
MCP review
Quiz on Model Context Protocol
Agents
Claude Code in action
Enhancements with MCP servers
Parallelizing Claude Code
Automated debugging
Computer Use
How Computer Use works
Qualities of agents
Final assessment
Final assessment quiz
Completion badge