Claude Academy
Quiz 5 of 8 · Claude with Amazon Bedrock
Quiz on Retrieval Augmented Generation
Quiz 5 · 4 min
Previous lesson: Contextual retrieval
Next lesson: Extended thinking

Course introduction
  Overview of Claude models

Working with the API
  Accessing the API
  Making a request
  Multi-turn conversations
  System prompts
  Temperature
  Streaming
  Controlling model output
  Structured data
  Quiz on working with the API

Prompt evaluations
  Prompt evaluation
  A typical eval workflow
  Generating test datasets
  Running the eval
  Model-based grading
  Code-based grading
  Quiz on prompt evaluations

Prompt engineering
  Prompt engineering
  Being clear and direct
  Being specific
  Structure with XML tags
  Providing examples
  Quiz on prompt engineering

Tool use
  Introducing tool use
  Tool functions
  JSON Schema for tools
  Handling tool use responses
  Running tool functions
  Sending tool results
  Multi-turn conversations with tools
  Adding multiple tools
  Batch tool use
  Structured data with tools
  Flexible tool extraction
  The text editor tool
  Quiz on tool use

Retrieval Augmented Generation
  Introducing Retrieval Augmented Generation
  Text chunking strategies
  Text embeddings
  The full RAG flow
  Implementing the RAG flow
  BM25 lexical search
  A multi-search RAG pipeline
  Reranking results
  Contextual retrieval
  Quiz on Retrieval Augmented Generation

Features of Claude
  Extended thinking
  Image support
  PDF support
  Citations
  Prompt caching
  Rules of prompt caching
  Quiz on features of Claude

Model Context Protocol
  Introducing MCP
  MCP clients
  Project setup
  Defining tools with MCP
  The server inspector
  Implementing a client
  Defining resources
  Accessing resources
  Defining prompts
  Prompts in the client
  MCP review
  Quiz on Model Context Protocol

Agents
  Claude Code in action
  Enhancements with MCP servers
  Parallelizing Claude Code
  Automated debugging
  Computer Use
  How Computer Use works
  Qualities of agents

Final assessment
  Final assessment quiz

Completion badge