Claude Academy
Quiz 4 of 8 · Claude with Amazon Bedrock
Quiz on tool use
Quiz 4 · 3 min
Course introduction
  Overview of Claude Models

Working with the API
  Accessing the API
  Making a request
  Multi-Turn conversations
  System prompts
  Temperature
  Streaming
  Controlling model output
  Structured data
  Quiz on working with the API

Prompt evaluations
  Prompt evaluation
  A typical eval workflow
  Generating test datasets
  Running the eval
  Model based grading
  Code based grading
  Quiz on prompt evaluations

Prompt engineering
  Prompt engineering
  Being clear and direct
  Being specific
  Structure with XML tags
  Providing examples
  Quiz on prompt engineering

Tool use
  Introducing tool use
  Tool functions
  JSON Schema for tools
  Handling tool use responses
  Running tool functions
  Sending tool results
  Multi-Turn conversations with tools
  Adding multiple tools
  Batch tool use
  Structured data with tools
  Flexible tool extraction
  The text editor tool
  Quiz on tool use

Retrieval Augmented Generation
  Introducing Retrieval Augmented Generation
  Text chunking strategies
  Text embeddings
  The full RAG flow
  Implementing the RAG flow
  BM25 lexical search
  A multi-search RAG pipeline
  Reranking results
  Contextual retrieval
  Quiz on Retrieval Augmented Generation

Features of Claude
  Extended thinking
  Image support
  PDF support
  Citations
  Prompt caching
  Rules of prompt caching
  Quiz on features of Claude

Model Context Protocol
  Introducing MCP
  MCP clients
  Project setup
  Defining tools with MCP
  The server inspector
  Implementing a client
  Defining resources
  Accessing resources
  Defining prompts
  Prompts in the client
  MCP review
  Quiz on Model Context Protocol

Agents
  Claude Code in action
  Enhancements with MCP servers
  Parallelizing Claude Code
  Automated debugging
  Computer Use
  How Computer Use works
  Qualities of agents

Final assessment
  Final assessment quiz

Completion badge