Claude Academy
Quiz 1 of 8 · Claude with Amazon Bedrock
Quiz on working with the API
Duration: 3 min
Previous lesson: Structured data
Next lesson: Prompt evaluation

Course introduction
  Overview of Claude models

Working with the API
  Accessing the API
  Making a request
  Multi-turn conversations
  System prompts
  Temperature
  Streaming
  Controlling model output
  Structured data
  Quiz on working with the API

Prompt evaluations
  Prompt evaluation
  A typical eval workflow
  Generating test datasets
  Running the eval
  Model-based grading
  Code-based grading
  Quiz on prompt evaluations

Prompt engineering
  Prompt engineering
  Being clear and direct
  Being specific
  Structure with XML tags
  Providing examples
  Quiz on prompt engineering

Tool use
  Introducing tool use
  Tool functions
  JSON Schema for tools
  Handling tool use responses
  Running tool functions
  Sending tool results
  Multi-turn conversations with tools
  Adding multiple tools
  Batch tool use
  Structured data with tools
  Flexible tool extraction
  The text editor tool
  Quiz on tool use

Retrieval Augmented Generation
  Introducing Retrieval Augmented Generation
  Text chunking strategies
  Text embeddings
  The full RAG flow
  Implementing the RAG flow
  BM25 lexical search
  A multi-search RAG pipeline
  Reranking results
  Contextual retrieval
  Quiz on Retrieval Augmented Generation

Features of Claude
  Extended thinking
  Image support
  PDF support
  Citations
  Prompt caching
  Rules of prompt caching
  Quiz on features of Claude

Model Context Protocol
  Introducing MCP
  MCP clients
  Project setup
  Defining tools with MCP
  The server inspector
  Implementing a client
  Defining resources
  Accessing resources
  Defining prompts
  Prompts in the client
  MCP review
  Quiz on Model Context Protocol

Agents
  Claude Code in action
  Enhancements with MCP servers
  Parallelizing Claude Code
  Automated debugging
  Computer Use
  How Computer Use works
  Qualities of agents

Final assessment
  Final assessment quiz