The hybrid retrieval approach we've built works well, but it doesn't always put the best result first. When a query contains specific terms or abbreviations, the right documents may be retrieved but ranked in the wrong order. For example, asking "What did the eng team do with INC-2023-Q4-011?" might return the cybersecurity section first, even though the software engineering section is more relevant to that query.
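
One plausible cause is on the keyword side of the search: "eng" and "engineering" are different tokens, so the abbreviation earns no credit. The minimal sketch below shows the effect with a plain term count rather than real BM25 scoring. The helper names and the section text are hypothetical.

```python
import re


def tokenize(text):
    # Keep hyphenated IDs such as INC-2023-Q4-011 as a single token
    return re.findall(r"[a-z0-9-]+", text.lower())


def keyword_score(query, document):
    # Simplified stand-in for BM25: count document tokens that match a query term
    terms = set(tokenize(query))
    return sum(1 for token in tokenize(document) if token in terms)


# Hypothetical section text, written only for this illustration
sections = {
    "cybersecurity": "Security reviewed INC-2023-Q4-011 and closed INC-2023-Q4-011.",
    "software_engineering": "Engineering worked on INC-2023-Q4-011.",
}

query = "What did the eng team do with INC-2023-Q4-011?"
ranking = sorted(
    sections,
    key=lambda name: keyword_score(query, sections[name]),
    reverse=True,
)
print(ranking)  # ['cybersecurity', 'software_engineering']
```

In this toy setup, the section that repeats the incident ID wins, because nothing in the scoring connects "eng" to "Engineering".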

LLM-Based Re-ranking

Re-ranking adds a post-processing step that runs after the results from your vector index and BM25 index have been merged. The concept is straightforward: take the merged results and ask Claude to reorder them by relevance to the user's question.

Re-ranking flow: VectorIndex and BM25Index results are merged, the re-ranker prompts Claude, and Claude returns a reordered list.

Here's how the process works:

  • Run your hybrid search (vector + BM25) as usual
  • Merge the results as before
  • Pass the merged results to a re-ranker function
  • The re-ranker builds a prompt from the user's question and the merged documents, then sends it to Claude
  • Claude returns a reordered list of the most relevant documents
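
The steps above can be sketched as a single function. This is a minimal outline, assuming each document is a dict with "id" and "content" keys and that the re-ranker returns IDs. All function names are hypothetical, and the merge step simply interleaves the two lists as a stand-in for whatever merging logic your retriever already uses.

```python
from itertools import chain, zip_longest


def merge_results(vector_hits, bm25_hits):
    # Placeholder merge: alternate between the lists and drop duplicate IDs
    merged, seen = [], set()
    for doc in chain.from_iterable(zip_longest(vector_hits, bm25_hits)):
        if doc is not None and doc["id"] not in seen:
            seen.add(doc["id"])
            merged.append(doc)
    return merged


def search_with_rerank(query, vector_search, bm25_search, reranker, k, candidates=10):
    # Run both searches and merge their results
    merged = merge_results(
        vector_search(query, candidates),
        bm25_search(query, candidates),
    )
    # Assumption: the re-ranker returns document IDs, most relevant first
    ranked_ids = reranker(merged, query, k)
    by_id = {doc["id"]: doc for doc in merged}
    return [by_id[doc_id] for doc_id in ranked_ids if doc_id in by_id][:k]


# Hypothetical stubs standing in for the two indexes and for Claude
a, b, c = ({"id": name, "content": f"Section {name}"} for name in "abc")
results = search_with_rerank(
    "example question",
    vector_search=lambda query, n: [a, b],
    bm25_search=lambda query, n: [c, a],
    reranker=lambda docs, query, k: ["b", "a"],
    k=2,
)
print([doc["id"] for doc in results])  # ['b', 'a']
```

The searches fetch more candidates than the final k on purpose: the re-ranker can only promote a document that retrieval already found.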

The Re-ranking Prompt

The re-ranking prompt should be clear and specific. You provide Claude with the user's question and all the candidate documents, then give it one simple task: return the most relevant documents in order of decreasing relevance.

A typical prompt structure looks like this:

You are tasked with finding the documents most relevant to a user's question.

<user_question>
What happened with INC-2023-Q4-011?
</user_question>

Here are documents that may be relevant:
<documents>
<document>Section 10...</document>
<document>Section 2...</document>
<document>Section 7...</document>
<document>Section 6...</document>
</documents>

Return the 3 most relevant docs, in order of decreasing relevance.
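
In code, you might fill in that template from the question, the candidate documents, and the number of results you want. The function name below is hypothetical, and escaping the text is an added assumption rather than part of the prompt shown above.

```python
from xml.sax.saxutils import escape


def build_rerank_prompt(question, documents, k):
    # Assumption: escape &, < and > so document text can't break the tags
    doc_lines = "\n".join(
        f"<document>{escape(text)}</document>" for text in documents
    )
    return (
        "You are tasked with finding the documents most relevant "
        "to a user's question.\n\n"
        f"<user_question>\n{escape(question)}\n</user_question>\n\n"
        "Here are documents that may be relevant:\n"
        f"<documents>\n{doc_lines}\n</documents>\n\n"
        f"Return the {k} most relevant docs, in order of decreasing relevance."
    )


prompt = build_rerank_prompt(
    "What happened with INC-2023-Q4-011?",
    ["Section 10...", "Section 2...", "Section 7...", "Section 6..."],
    k=3,
)
print(prompt)
```

The tags mark where the question ends and where each document begins, which helps keep document text from being read as instructions.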

Efficiency Considerations

Asking Claude to return full text chunks would be inefficient: the response is generated token by token, so you'd be waiting for Claude to copy text you already have. Instead, assign each text chunk a unique ID ahead of time, then ask Claude to return just those IDs in order of relevance.

This approach is much faster because Claude only needs to return a simple list like ["1p5g", "51n3", "ab83"] instead of copying entire document sections.
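
One way to handle both halves of this, assigning IDs and mapping them back to text, is sketched below. The four-character format mirrors the example IDs above, while the function names and the random generation scheme are assumptions.

```python
import random
import string

ALPHABET = string.ascii_lowercase + string.digits


def assign_ids(chunks, length=4, seed=None):
    # Assumption: short random IDs, regenerated whenever they collide
    if len(chunks) > len(ALPHABET) ** length:
        raise ValueError("ID length is too short for this many chunks")
    rng = random.Random(seed)
    chunks_by_id = {}
    for chunk in chunks:
        doc_id = "".join(rng.choices(ALPHABET, k=length))
        while doc_id in chunks_by_id:
            doc_id = "".join(rng.choices(ALPHABET, k=length))
        chunks_by_id[doc_id] = chunk
    return chunks_by_id


def resolve_ids(ranked_ids, chunks_by_id):
    # Keep Claude's order, but skip repeated or unrecognized IDs
    unique_ids = dict.fromkeys(ranked_ids)
    return [chunks_by_id[doc_id] for doc_id in unique_ids if doc_id in chunks_by_id]


# Hypothetical ID-to-chunk mapping
lookup = {"1p5g": "Section 2...", "51n3": "Section 10...", "ab83": "Section 7..."}
print(resolve_ids(["51n3", "1p5g"], lookup))  # ['Section 10...', 'Section 2...']
```

Filtering unknown IDs is cheap insurance: if the model mistypes one, you lose a single result instead of raising a KeyError.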

Implementation

Your retriever calls the re-ranker function automatically after the initial hybrid search. Here's the basic structure:

python
def reranker_fn(docs, query_text, k):
    # Format documents with IDs
    joined_docs = "\n".join([
        f"<document><document_id>{doc['id']}</document_id>"
        f"<document_content>{doc['content']}</document_content></document>"
        for doc in docs
    ])
    
    # Create prompt with user question and documents
    prompt = f"""You are about to be given a set of documents...
    {query_text}
    {joined_docs}
    """
    
    # Get Claude's response and parse the document IDs
    result = chat(messages, stop_sequences=["```"])
    return json.loads(result["text"])["document_ids"]
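
The function relies on a chat helper that isn't shown here. A minimal sketch of one possible version follows, assuming the Anthropic Python SDK's client.messages.create call. The make_chat name and the max_tokens default are hypothetical, and your own helper may differ.

```python
def make_chat(client, model, max_tokens=1000):
    # Hypothetical factory: binds a client and model name to a chat() helper
    def chat(messages, stop_sequences=None):
        params = {"model": model, "max_tokens": max_tokens, "messages": messages}
        # Only send stop_sequences when the caller provides some
        if stop_sequences:
            params["stop_sequences"] = stop_sequences
        response = client.messages.create(**params)
        # Join the text blocks into the {"text": ...} shape reranker_fn reads
        text = "".join(
            block.text for block in response.content if block.type == "text"
        )
        return {"text": text}

    return chat
```

You would pass in an anthropic.Anthropic() client and the name of the model you want to use. Taking the client as an argument also lets you substitute a fake one when testing the re-ranker offline.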

Results

When you test the re-ranker with queries like "What did the eng team do with INC-2023-Q4-011?", you should see more relevant results at the top. Claude can read "eng team" as the engineering team and rank the software engineering section above other sections that merely mention the incident.
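
To check this across several queries instead of by eye, one option is mean reciprocal rank, which scores how close the expected document is to the top. The sketch below assumes each search function returns a list of IDs. The names and the two rankings are hypothetical placeholders, not measured results.

```python
def reciprocal_rank(ranked_ids, expected_id):
    # 1.0 for first place, 0.5 for second, 0.0 if the ID is missing
    if expected_id not in ranked_ids:
        return 0.0
    return 1 / (ranked_ids.index(expected_id) + 1)


def mean_reciprocal_rank(search, cases):
    # cases is a non-empty list of (query, expected_id) pairs
    scores = [reciprocal_rank(search(query), expected) for query, expected in cases]
    return sum(scores) / len(scores)


# Hypothetical test case and stub searches with hard-coded rankings
cases = [("What did the eng team do with INC-2023-Q4-011?", "software")]
hybrid_only = mean_reciprocal_rank(lambda query: ["cyber", "software"], cases)
with_rerank = mean_reciprocal_rank(lambda query: ["software", "cyber"], cases)
print(hybrid_only, with_rerank)  # 0.5 1.0
```

Running the same cases with and without the re-ranker shows whether it helps on your own documents.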

The trade-off is clear: re-ranking increases latency because every search now waits for Claude's response, but it can significantly improve result ordering because Claude judges relevance from the meaning of the question and each document.
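
To see what that latency costs in your own setup, you could time the two stages separately. This is a minimal sketch with hypothetical names. It assumes the re-ranker takes the same (docs, query_text, k) arguments as reranker_fn, and the cap of 20 candidates is an arbitrary choice.

```python
import time


def timed_search(query, hybrid_search, reranker, k, max_candidates=20):
    start = time.perf_counter()
    # Assumption: cap the candidates to keep the re-ranking prompt short
    candidates = hybrid_search(query)[:max_candidates]
    retrieved = time.perf_counter()
    ranked_ids = reranker(candidates, query, k)
    finished = time.perf_counter()
    timings = {
        "search_seconds": retrieved - start,
        "rerank_seconds": finished - retrieved,
    }
    return ranked_ids, timings


# Hypothetical stubs; swap in your retriever and re-ranker for real timings
ranked_ids, timings = timed_search(
    "example question",
    hybrid_search=lambda query: [{"id": str(i), "content": ""} for i in range(50)],
    reranker=lambda docs, query, k: [doc["id"] for doc in docs][-k:],
    k=2,
)
print(ranked_ids)  # ['18', '19']
```

A lower cap means a shorter prompt, but a relevant document that falls outside it can no longer be promoted.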