Prompt caching in Claude stores the computational work done on your messages so that follow-up requests can reuse it. This makes those requests cheaper and faster, but only when they repeat content you have already sent.

[Figure: Claude writes the work done on the prompt "Please summarize this" to the cache, then reads it on the follow-up request.]

The process has two phases: the initial request writes to the cache, and follow-up requests read from it. Cached work lives for only 5 minutes, so the feature is most useful when the repeated requests arrive close together.
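The write-then-read pattern can be illustrated with a small in-memory model. This is a minimal sketch, not how Claude implements its cache: `ToyPromptCache`, its `request` method, and the injectable clock are hypothetical, and the sketch assumes that each read restarts the 5-minute timer.

```python
import time

TTL_SECONDS = 5 * 60  # the 5-minute cache lifetime


class ToyPromptCache:
    """Hypothetical model of the two-phase write/read pattern."""

    def __init__(self, clock=time.monotonic):
        self._clock = clock
        self._last_used = {}  # prompt -> time of the last write or read

    def request(self, prompt):
        now = self._clock()
        last_used = self._last_used.get(prompt)
        is_fresh = last_used is not None and now - last_used < TTL_SECONDS
        # Assumption: a read refreshes the entry just as a write does.
        self._last_used[prompt] = now
        return "read" if is_fresh else "write"


# A fake clock lets the example skip ahead without sleeping.
now = [0.0]
cache = ToyPromptCache(clock=lambda: now[0])

first = cache.request("Please summarize this")   # "write": nothing cached yet
now[0] += 60
second = cache.request("Please summarize this")  # "read": 1 minute later
now[0] += TTL_SECONDS
third = cache.request("Please summarize this")   # "write": the entry expired
```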

Cache Points

Prompt caching isn't enabled automatically. You control what gets cached by adding cache point parts to your messages. A cache point tells Claude to cache the work done for everything that comes before it.

[Figure: A user message like the code below, with an arrow labeling the highlighted cachePoint part after the "Long prompt" text.]

Here's how you add a cache point to a user message:

python
user_message = {
  "role": "user",
  "content": [
    {"text": "Long prompt"},  # placeholder for the content you want cached
    {"cachePoint": {"type": "default"}}  # work for everything above is cached
  ]
}

The key rule: work done for content before the cache point is cached, and work done for content after it is not.
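One way to see the rule is to split a message's content at its cache point. The sketch below assumes a single cache point per message; the helper `split_at_cache_point` and the sample text are hypothetical and only mirror the rule locally.

```python
def split_at_cache_point(content):
    """Hypothetical helper: return (cached_parts, uncached_parts)."""
    for index, part in enumerate(content):
        if "cachePoint" in part:
            # Parts before the marker are cached; parts after it are not.
            return content[:index], content[index + 1:]
    # Without a cache point, nothing is cached.
    return [], list(content)


content = [
    {"text": "Summarize this long text"},
    {"cachePoint": {"type": "default"}},
    {"text": "Focus on the conclusion"},  # sample text for illustration
]

cached, uncached = split_at_cache_point(content)
```

This suggests a simple layout: put the stable content first, then the cache point, then whatever changes from request to request.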

How Cache Points Work

[Figure: Initial request. Claude's work on "Summarize this long text" before the cache point is cached, but its work on "Focus on" is not.]

When you make an initial request with a cache point, Claude processes all the content and stores the work done up to that cache point. On follow-up requests, if the content before the cache point is identical, Claude reads the previously processed work from cache instead of reprocessing it.

[Figure: Claude reads cached work for "Summarize this long text" and processes only the three parts after the cache point.]
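To check whether a request wrote to or read from the cache, you can inspect the token usage in the response. This sketch assumes the Amazon Bedrock Converse API (a `bedrock-runtime` client from boto3), whose usage data reports `cacheWriteInputTokens` and `cacheReadInputTokens`. The function `ask` and its parameter names are hypothetical.

```python
def ask(client, model_id, document, instruction):
    """Hypothetical helper: send a cached document plus a per-request instruction."""
    message = {
        "role": "user",
        "content": [
            {"text": document},                   # identical on every request
            {"cachePoint": {"type": "default"}},
            {"text": instruction},                # free to change
        ],
    }
    # Assumption: client is a boto3 "bedrock-runtime" client.
    response = client.converse(modelId=model_id, messages=[message])
    usage = response["usage"]
    # Default to 0 in case a cache field is absent from the response.
    return {
        "written": usage.get("cacheWriteInputTokens", 0),
        "read": usage.get("cacheReadInputTokens", 0),
    }
```

If you call `ask` twice with the same long document and different instructions, the first call should report written tokens and the second should report read tokens.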

The match must be exact. Even a small change, such as adding "Please" to the beginning of your prompt, prevents a cache read and forces Claude to process everything from scratch.

[Figure: The prompt now begins with "Please", so it no longer matches the cached work for "Summarize this".]
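The exact-match rule can be modeled by deriving a key from the content before the cache point. This is only a sketch: the SHA-256 hash is a stand-in for however the service actually matches content, and `prefix_key` and the sample instructions are hypothetical.

```python
import hashlib
import json

CACHE_POINT = {"cachePoint": {"type": "default"}}


def prefix_key(content):
    """Hypothetical helper: hash the parts before the first cache point."""
    prefix = []
    for part in content:
        if "cachePoint" in part:
            break
        prefix.append(part)
    # Assumption: a hash of the serialized prefix stands in for real matching.
    return hashlib.sha256(json.dumps(prefix).encode("utf-8")).hexdigest()


original = [{"text": "Summarize this"}, CACHE_POINT, {"text": "Focus on A"}]
new_suffix = [{"text": "Summarize this"}, CACHE_POINT, {"text": "Focus on B"}]
new_prefix = [{"text": "Please summarize this"}, CACHE_POINT, {"text": "Focus on A"}]

suffix_change_hits = prefix_key(original) == prefix_key(new_suffix)  # True
prefix_change_hits = prefix_key(original) == prefix_key(new_prefix)  # False
```

Changes after the cache point leave the key intact, while any change before it produces a different key.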

Caching Across Messages

The content covered by a cache point can span multiple messages, including assistant messages. This means you can cache an entire conversation history up to a chosen point.

[Figure: A summarize request, an assistant summary, then a user message ending in a cache point, so work for all three is cached.]

For example, you might have a conversation with a user message, assistant response, and another user message, with a cache point at the end. All the processing work for that entire conversation thread gets cached and can be reused.
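A three-message conversation like this one might be built as follows. It is a minimal sketch; the helper `with_cache_point` and the message text are hypothetical placeholders.

```python
import copy


def with_cache_point(messages):
    """Hypothetical helper: copy messages and end the last one with a cache point."""
    result = copy.deepcopy(messages)  # leave the stored history unchanged
    result[-1]["content"].append({"cachePoint": {"type": "default"}})
    return result


# Placeholder text stands in for a real, much longer conversation.
history = [
    {"role": "user", "content": [{"text": "Summarize this long text"}]},
    {"role": "assistant", "content": [{"text": "Here is a summary"}]},
    {"role": "user", "content": [{"text": "Make it shorter"}]},
]

messages = with_cache_point(history)
```

Copying the history first keeps old cache points from piling up in the stored conversation as new turns are added.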

Minimum Content Length

Content must be at least 1024 tokens long to be cached. This is the sum of all messages and parts you're trying to cache before the cache point.

[Figure: Two conversations with a cache point. A single "Hi there!" is not cached, but "Hi there!" duplicated 503 times is cached.]

A single "Hi there!" message falls short of the 1024-token minimum, so nothing gets cached. Repeating "Hi there!" about 500 times exceeds 1024 tokens and qualifies for caching.
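A rough pre-check can hint at whether content is long enough to cache. This sketch assumes about 4 characters per token, which is a rule of thumb rather than Claude's tokenizer, and the helper `likely_cacheable` is hypothetical.

```python
MIN_TOKENS = 1024
CHARS_PER_TOKEN = 4  # assumption: a rough heuristic, not a real tokenizer


def likely_cacheable(messages):
    """Hypothetical helper: estimate tokens before the first cache point."""
    chars = 0
    for message in messages:
        for part in message["content"]:
            if "cachePoint" in part:
                return chars // CHARS_PER_TOKEN >= MIN_TOKENS
            chars += len(part.get("text", ""))
    return False  # no cache point, so nothing is cached


def user_message(text):
    """Build a user message that ends with a cache point."""
    return {
        "role": "user",
        "content": [{"text": text}, {"cachePoint": {"type": "default"}}],
    }


short = likely_cacheable([user_message("Hi there!")])            # False
repeated = likely_cacheable([user_message("Hi there! " * 500)])  # True
```

Near the threshold the estimate can be wrong in either direction, so the token counts reported in the response are the better guide.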

Cache Point Locations

Cache points aren't restricted to user messages. You can also add them to system prompts and tool definitions, which are the most common places to cache.

[Figure: The tools and system code shown below, labeled "Tool definitions will be cached" and "System prompt will be cached".]

For tool definitions:

python
# The two tool schemas are assumed to be defined elsewhere
tools = [
  {"toolSpec": add_duration_to_datetime_schema},
  {"toolSpec": get_current_datetime_schema},
  {"cachePoint": {"type": "default"}}  # caches both tool definitions
]

For system prompts:

python
system = [
  {"text": "You are a senior software..."},
  {"cachePoint": {"type": "default"}}  # caches the system prompt
]

System prompts and tool lists rarely change between requests, so they are the content most likely to match the cache and the most valuable to cache.
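Both cached sections can be sent in the same request. The sketch below assumes the Amazon Bedrock Converse API, where tools are passed under `toolConfig`; the helper `build_request`, the model ID, the user question, and the contents of the tool schema are hypothetical.

```python
CACHE_POINT = {"cachePoint": {"type": "default"}}

# Hypothetical schema contents, for illustration only.
get_current_datetime_schema = {
    "name": "get_current_datetime",
    "description": "Returns the current date and time.",
    "inputSchema": {"json": {"type": "object", "properties": {}}},
}


def build_request(model_id, system_text, tool_schemas, user_text):
    """Hypothetical helper: build keyword arguments for a Converse call."""
    tools = [{"toolSpec": schema} for schema in tool_schemas]
    return {
        "modelId": model_id,
        # Stable sections end with a cache point.
        "system": [{"text": system_text}, CACHE_POINT],
        "toolConfig": {"tools": tools + [CACHE_POINT]},
        # The user message changes each time, so it has no cache point.
        "messages": [{"role": "user", "content": [{"text": user_text}]}],
    }


request = build_request(
    "your-model-id",  # placeholder
    "You are a senior software...",
    [get_current_datetime_schema],
    "What time is it?",
)
```

With a boto3 `bedrock-runtime` client, the result could be sent as `client.converse(**request)`. The minimum length still applies, so a prompt and tool list as short as these would not be cached.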