Now that we have our evaluation dataset ready, it's time to build the core evaluation pipeline. This involves taking each test case, merging it with our prompt, feeding it to Claude, and then grading the results.

[Figure: A prompt with a question placeholder, three test questions such as "What's 2+2?", and Claude's replies such as "2 + 2 = 4".]

The workflow has four steps: take each test case from the dataset, merge it into the prompt template, send the merged prompt to Claude, and score the output with a grader.

Building the Core Functions

The evaluation pipeline consists of three functions, each with a single responsibility: run_prompt, run_test_case, and run_eval. Let's start with the simplest one, which executes a single prompt.

The run_prompt Function

This function merges a test case into our prompt template, sends the result to Claude, and returns the response:

python
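def run_prompt(test_case):
    """Merges the prompt and test case input, then returns Claude's response"""
    # Insert this test case's task into the prompt template
    prompt = f"""
Please solve the following task:

{test_case["task"]}
"""

    # add_user_message and chat are assumed to be defined already
    messages = []  # Fresh conversation for every test case
    add_user_message(messages, prompt)
    output = chat(messages)
    return output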

For now, we're keeping the prompt deliberately simple. It includes no formatting instructions, so Claude will likely return more verbose output than we need. We'll refine the prompt later as we iterate on our evaluation results.
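
The run_prompt function relies on two helpers, add_user_message and chat, that aren't shown in this section. Here is a minimal sketch of what they might look like, assuming messages are role/content dictionaries. It reads the response by block type, because the first block isn't always the answer. The make_chat factory, the fake client, the model name, and the max_tokens value are hypothetical, and are only here so the example runs offline.

```python
from types import SimpleNamespace


def add_user_message(messages, text):
    """Assumed behavior: appends a user turn to the list in place"""
    messages.append({"role": "user", "content": text})


def make_chat(client, model, max_tokens=1000):
    """Hypothetical factory: returns a chat(messages) function bound to a client"""
    def chat(messages):
        response = client.messages.create(
            model=model, max_tokens=max_tokens, messages=messages
        )
        # Read by block type: the first block isn't always the answer
        return "".join(
            block.text for block in response.content if block.type == "text"
        )

    return chat


def fake_create(**kwargs):
    """Hypothetical stand-in for the API call: always gives the same reply"""
    return SimpleNamespace(content=[SimpleNamespace(type="text", text="2 + 2 = 4")])


fake_client = SimpleNamespace(messages=SimpleNamespace(create=fake_create))
chat = make_chat(fake_client, model="placeholder-model")

messages = []
add_user_message(messages, "What's 2+2?")
print(chat(messages))  # 2 + 2 = 4
```

To get real responses, you would pass an actual API client and a valid model name to make_chat instead of the fake ones.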

The run_test_case Function

This function orchestrates running a single test case and grading the result:

python
def run_test_case(test_case):
    """Calls run_prompt, then grades the result"""
    output = run_prompt(test_case)
    
    # TODO - Grading
    score = 10
    
    return {
        "output": output,
        "test_case": test_case,
        "score": score
    }

For now, we're using a hardcoded score of 10. The grading logic is where we'll spend significant time in upcoming sections, but this placeholder lets us test the overall pipeline structure.
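
One way to keep the placeholder easy to replace is to pass the grader in as a function. This is a sketch rather than part of the pipeline we're building: the grader parameter, fixed_grader, mentions_four_grader, and the stubbed run_prompt are all hypothetical names, and the grader signature is an assumption.

```python
def run_prompt(test_case):
    """Hypothetical stub that stands in for the real call to Claude"""
    return "2 + 2 = 4"


def fixed_grader(test_case, output):
    """Hypothetical grader that reproduces the hardcoded score"""
    return 10


def mentions_four_grader(test_case, output):
    """Hypothetical toy grader: 9 if the output contains "4", otherwise 1"""
    return 9 if "4" in output else 1


def run_test_case(test_case, grader=fixed_grader):
    """Calls run_prompt, then scores the output with the given grader"""
    output = run_prompt(test_case)
    # Assumed signature: grader(test_case, output) returns a number
    score = grader(test_case, output)
    return {"output": output, "test_case": test_case, "score": score}


case = {"task": "What's 2+2?"}
print(run_test_case(case)["score"])  # 10
print(run_test_case(case, grader=mentions_four_grader)["score"])  # 9
```

With this shape, changing how outputs are scored doesn't require editing run_test_case itself.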

The run_eval Function

This is the main orchestrator that processes the entire dataset:

python
def run_eval(dataset):
    """Calls run_test_case on each case in the dataset and collects the results"""
    results = []
    
    for test_case in dataset:
        result = run_test_case(test_case)
        results.append(result)
    
    return results

This function loops through every test case in our dataset, processes each one, and collects all the results into a single list.
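
To see how the three functions fit together without making any API calls, you can do a dry run. This minimal sketch condenses them and swaps in a hypothetical chat stub that echoes the task back; the two-item dataset is sample data made for illustration.

```python
def add_user_message(messages, text):
    """Appends a user turn to the list in place"""
    messages.append({"role": "user", "content": [{"text": text}]})


def chat(messages):
    """Hypothetical stub: echoes the last line of the prompt instead of calling Claude"""
    last_line = messages[-1]["content"][0]["text"].strip().splitlines()[-1]
    return f"echo: {last_line}"


def run_prompt(test_case):
    prompt = f"Please solve the following task:\n\n{test_case['task']}\n"
    messages = []
    add_user_message(messages, prompt)
    return chat(messages)


def run_test_case(test_case):
    output = run_prompt(test_case)
    return {"output": output, "test_case": test_case, "score": 10}


def run_eval(dataset):
    # One result per test case, in dataset order
    return [run_test_case(test_case) for test_case in dataset]


# Hypothetical dataset used only for the dry run
dataset = [{"task": "What's 2+2?"}, {"task": "What's 3+3?"}]
results = run_eval(dataset)

for result in results:
    print(result["score"], result["output"])
# 10 echo: What's 2+2?
# 10 echo: What's 3+3?
```

Because the stub echoes its input, a dry run like this confirms that each task actually reaches the prompt and that results come back in the same order as the dataset.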

Running the Evaluation

To execute the pipeline, we load the dataset from dataset.json and pass it to run_eval:

python
import json

with open("dataset.json", "r") as f:
    dataset = json.load(f)

results = run_eval(dataset)

Expect this to take a while. run_eval sends one request at a time and waits for each response, so even with Claude Haiku a full dataset can take 30 seconds or more. We'll cover optimization techniques later.
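
If you want feedback while you wait, you can print progress as each case finishes. This is a minimal sketch: run_eval_with_progress is a hypothetical variant of run_eval, and the stubbed run_test_case uses a short sleep as an assumed stand-in for API latency.

```python
import time


def run_test_case(test_case):
    """Hypothetical stub: sleeps briefly to imitate waiting on the API"""
    time.sleep(0.01)
    return {"output": "stub output", "test_case": test_case, "score": 10}


def run_eval_with_progress(dataset):
    """Hypothetical variant of run_eval that reports progress and elapsed time"""
    results = []
    start = time.perf_counter()

    for index, test_case in enumerate(dataset, start=1):
        results.append(run_test_case(test_case))
        # Total time since the run started, not the time for this case alone
        elapsed = time.perf_counter() - start
        print(f"{index}/{len(dataset)} done, {elapsed:.2f}s elapsed")

    return results


# Hypothetical dataset used only for this example
dataset = [{"task": "What's 2+2?"}, {"task": "What's 3+3?"}]
results = run_eval_with_progress(dataset)
```

This doesn't make the run any faster, but it shows how the total time grows with each additional test case.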

Examining the Results

Once the evaluation completes, you can inspect the results with formatted JSON output:

python
print(json.dumps(results, indent=2))

The results are a list of dictionaries, printed as a JSON array with one object per test case. Each object holds Claude's output (which tends to be verbose without formatting constraints), the original test case, and the score.
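
Verbose outputs can make the full JSON dump hard to scan. Here is a minimal sketch of a one-line-per-case view built from the same three keys; the summarize helper, its width parameter, and the sample entry are hypothetical and don't come from a real run.

```python
import textwrap

# Hypothetical entry in the shape returned by run_test_case (not a real response)
results = [
    {
        "output": "Sure! Let's work through this step by step.\n\n2 + 2 = 4",
        "test_case": {"task": "What's 2+2?"},
        "score": 10,
    }
]


def summarize(results, width=30):
    """Hypothetical helper: one line per result with score, task, and output preview"""
    lines = []
    for result in results:
        # shorten collapses whitespace and truncates at a word boundary
        preview = textwrap.shorten(result["output"], width=width, placeholder="...")
        task = result["test_case"]["task"]
        lines.append(f"[{result['score']}] {task} -> {preview}")
    return lines


print("\n".join(summarize(results)))
```

A compact view is handy for spotting odd cases; go back to the full JSON when you need to read a complete response.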

[Figure: Grader stage of the eval pipeline highlighted. The three question and answer pairs go into a grader and are scored 10, 4, and 9.]

What We've Accomplished

At this point, we've successfully implemented the core evaluation pipeline. We can:

  • Take test cases from our dataset
  • Merge them with prompt templates
  • Get responses from Claude
  • Collect and organize all the results

The missing piece is real grading: right now, every response gets the same fixed score. The next step is building graders that can judge whether Claude's outputs are correct, which is where most of the sophistication in an evaluation system lies.

This pipeline may look simple, but it is the foundation most AI evaluation systems are built on. The complexity lies in the grading logic and prompt optimization, not in the orchestration that runs the tests.