Now we're at the final step of the tool use workflow. After running our tools and collecting the results, we send everything back to Claude so it can give the user a complete response.

Our server sends Claude "What time is it?", the assistant text and tool use part, then a user message with the tool result.

The process has three parts: take all the tool result parts we generated, package them into a single user message, and send the entire conversation history back to Claude along with the original tool schemas.
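
To make the target concrete, here is a minimal sketch of the history we want to end up with. It assumes the Amazon Bedrock Converse message layout, which is where field names like toolUse and toolResult appear. The ID "tooluse_example" and the assistant's text are hypothetical placeholders; real values come from Claude's response.

```python
import json

# Assumption: Bedrock Converse layout (a role plus a list of content parts).
tool_use_id = "tooluse_example"  # hypothetical ID; Claude's response supplies the real one

messages = [
    # 1. The user's original question
    {"role": "user", "content": [{"text": "What time is it?"}]},
    # 2. Claude's reply: a text part followed by a toolUse part
    {
        "role": "assistant",
        "content": [
            {"text": "Let me check the current time."},  # hypothetical wording
            {
                "toolUse": {
                    "toolUseId": tool_use_id,
                    "name": "get_current_datetime",
                    "input": {},
                }
            },
        ],
    },
    # 3. Our tool result, sent back under the user role with the same ID
    {
        "role": "user",
        "content": [
            {
                "toolResult": {
                    "toolUseId": tool_use_id,
                    "content": [{"text": json.dumps("2025-04-03 12:54:00")}],
                    "status": "success",
                }
            }
        ],
    },
]

print([message["role"] for message in messages])  # ['user', 'assistant', 'user']
```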

Adding the Assistant Message

First, we make sure our conversation history is complete. Claude's initial response contains the tool use request, so we add that response to our message history using add_assistant_message().

The assistant message, holding a text part and a toolUse part, highlighted in the history our server sends to Claude.

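This step matters because each tool result refers back to a tool use request by ID, so that request has to be present in the history. It also keeps the conversation in the right order: user question → assistant tool request → tool results → final assistant response.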
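
A minimal sketch of how add_assistant_message() could be written, assuming it accepts either a plain string or a list of parts. The function body, the sample parts, and the ID are illustrative assumptions rather than the notebook's exact code.

```python
def add_assistant_message(messages, content):
    """Append an assistant turn to the history (assumed implementation)."""
    # Wrap a plain string in a text part; keep a list of parts unchanged
    if isinstance(content, str):
        content = [{"text": content}]
    messages.append({"role": "assistant", "content": content})


messages = [{"role": "user", "content": [{"text": "What time is it?"}]}]

# Hypothetical parts standing in for Claude's first response
parts = [
    {"text": "Let me check the current time."},
    {
        "toolUse": {
            "toolUseId": "tooluse_example",
            "name": "get_current_datetime",
            "input": {},
        }
    },
]

# Store all the parts, not just the text, so the toolUse request is preserved
add_assistant_message(messages, parts)
```

Passing parts rather than text is the important choice here: storing only the text would drop the toolUse part that the tool result needs to match.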

Running Tools and Creating Tool Results

The run_tools() function processes all the tool use requests from Claude's response and creates properly formatted tool result parts. Each tool result includes:

  • The tool use ID (matching the original request)
  • The actual output from running the tool
  • A status indicating success or error

Notebook code calling run_tool in a try block and putting json.dumps of the output, or the error text, into each toolResult.

The function handles both outcomes. A successful call returns its output serialized with json.dumps, and a failed call returns the error text instead of crashing, so every tool use request gets a matching result in the structure Claude expects.
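
The logic described above can be sketched as follows. The function bodies, the date_format parameter, the error message wording, and the sample IDs are assumptions for illustration, and the field names assume the Amazon Bedrock Converse layout. The second request names a hypothetical tool that doesn't exist, to exercise the error path.

```python
import json
from datetime import datetime


def get_current_datetime(date_format="%Y-%m-%d %H:%M:%S"):
    # Assumption: the tool takes an optional date_format argument
    return datetime.now().strftime(date_format)


def run_tool(name, tool_input):
    # Dispatch on the tool name Claude asked for
    if name == "get_current_datetime":
        return get_current_datetime(**tool_input)
    raise ValueError(f"Unknown tool: {name}")


def run_tools(parts):
    """Return one toolResult part per toolUse part (assumed implementation)."""
    results = []
    for part in parts:
        if "toolUse" not in part:
            continue  # skip text parts
        tool_use = part["toolUse"]
        try:
            text = json.dumps(run_tool(tool_use["name"], tool_use["input"]))
            status = "success"
        except Exception as exc:
            # Report the failure to Claude instead of raising it
            text = f"Error: {exc}"
            status = "error"
        results.append(
            {
                "toolResult": {
                    "toolUseId": tool_use["toolUseId"],
                    "content": [{"text": text}],
                    "status": status,
                }
            }
        )
    return results


# Hypothetical requests: one valid tool and one unknown tool
parts = [
    {"text": "Let me check."},
    {"toolUse": {"toolUseId": "id_1", "name": "get_current_datetime", "input": {}}},
    {"toolUse": {"toolUseId": "id_2", "name": "missing_tool", "input": {}}},
]
results = run_tools(parts)
print([r["toolResult"]["status"] for r in results])  # ['success', 'error']
```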

Adding Tool Results to the Conversation

Once we have our tool results, we add them to the conversation using add_user_message():

python
# parts comes from Claude's first response and contains the toolUse requests
add_user_message(messages, run_tools(parts))

This creates a single user message containing all the tool result parts. The history now holds the question, the tool request, and the results, which is everything Claude needs to provide a final response.

The printed messages list has three messages, ending in a user tool result "2025-04-03 12:54:00" with status "success".
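
A minimal sketch of add_user_message(), assuming it accepts either a string or a list of parts, together with a hypothetical helper, unanswered_tool_ids(), that checks whether every tool use request has a matching result. The sample ID is a placeholder.

```python
def add_user_message(messages, content):
    """Append a user turn to the history (assumed implementation)."""
    if isinstance(content, str):
        content = [{"text": content}]
    messages.append({"role": "user", "content": content})


def unanswered_tool_ids(messages):
    """Hypothetical helper: IDs of toolUse parts with no matching toolResult."""
    all_parts = [part for message in messages for part in message["content"]]
    requested = {p["toolUse"]["toolUseId"] for p in all_parts if "toolUse" in p}
    answered = {p["toolResult"]["toolUseId"] for p in all_parts if "toolResult" in p}
    return requested - answered


messages = []
add_user_message(messages, "What time is it?")
messages.append(
    {
        "role": "assistant",
        "content": [
            {"toolUse": {"toolUseId": "id_1", "name": "get_current_datetime", "input": {}}}
        ],
    }
)
before = unanswered_tool_ids(messages)  # {'id_1'}: the request has no result yet

add_user_message(
    messages,
    [
        {
            "toolResult": {
                "toolUseId": "id_1",
                "content": [{"text": '"2025-04-03 12:54:00"'}],
                "status": "success",
            }
        }
    ],
)
after = unanswered_tool_ids(messages)  # set(): every request is answered
```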

Final Call to Claude

The last step is sending everything back to Claude. The request needs two things:

  • The complete message history (user → assistant → user)
  • The original tool schemas

python
# Send the full history plus the same tool schema used in the first call
text, parts = chat(messages, tools=[get_current_datetime_schema])

Including the tool schemas is crucial. Claude doesn't retain anything from the first request, so without the schemas the history would refer to a tool that has no definition, and Claude would have no description of what get_current_datetime does.

The messages list ends with the tool result "2025-04-03 12:54:00" and status "success", then the cell calls chat again.
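
To show where the schemas end up in the request, here is a sketch of how chat() might attach them, assuming the Amazon Bedrock Converse request and response layout. FakeClient is a hypothetical stand-in for a real client so the example runs offline, and the model ID, schema contents, and canned reply are placeholders.

```python
class FakeClient:
    """Hypothetical stand-in that records the request and returns a canned reply."""

    def converse(self, **request):
        self.last_request = request
        reply = [{"text": "The current date and time is 2025-04-03, 12:54:00."}]
        return {"output": {"message": {"role": "assistant", "content": reply}}}


client = FakeClient()
model_id = "example-model-id"  # placeholder, not a real model ID


def chat(messages, tools=None):
    """Send the history and return (text, parts) (assumed implementation)."""
    request = {"modelId": model_id, "messages": messages}
    if tools:
        # Each schema already has its toolSpec wrapper
        request["toolConfig"] = {"tools": tools}
    response = client.converse(**request)
    parts = response["output"]["message"]["content"]
    # Join the text parts for display; return all parts for the history
    text = "\n".join(part["text"] for part in parts if "text" in part)
    return text, parts


# Placeholder schema contents
get_current_datetime_schema = {
    "toolSpec": {
        "name": "get_current_datetime",
        "description": "Returns the current date and time.",
        "inputSchema": {"json": {"type": "object", "properties": {}}},
    }
}

# Shortened history; a real call would include all three messages
messages = [{"role": "user", "content": [{"text": "What time is it?"}]}]
text, parts = chat(messages, tools=[get_current_datetime_schema])
```

Because the tools list is rebuilt into each request, leaving out the tools argument on the second call would send the history with no tool definitions at all.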

Success

When everything works correctly, Claude reads the tool results and gives a complete, informed response. In our example, Claude took the timestamp our tool returned and phrased it as a natural reply: "The current date and time is 2025-04-03, 12:54:00."

This demonstrates that our tool integration is working properly. While Claude knows the current date, it doesn't have access to real-time information like the exact current time - which is exactly what our tool provided.

The complete tool use cycle is now working: Claude requests a tool, we execute it and return the results, and Claude incorporates that information into its final response to the user.
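
The whole cycle can be sketched as one loop. Everything here is a simplified assumption so it runs offline: run_conversation(), make_scripted_chat(), fixed_run_tools(), and the max_turns limit are hypothetical names, Claude's replies are scripted, and the tool always returns the timestamp from our example.

```python
import json


def make_scripted_chat(replies):
    """Hypothetical stand-in for chat() that replays prepared responses."""
    remaining = iter(replies)

    def chat(messages, tools):
        parts = next(remaining)
        text = "\n".join(part["text"] for part in parts if "text" in part)
        return text, parts

    return chat


def fixed_run_tools(parts):
    """Hypothetical run_tools() that always returns the same timestamp."""
    return [
        {
            "toolResult": {
                "toolUseId": part["toolUse"]["toolUseId"],
                "content": [{"text": json.dumps("2025-04-03 12:54:00")}],
                "status": "success",
            }
        }
        for part in parts
        if "toolUse" in part
    ]


def run_conversation(chat, run_tools, question, tools, max_turns=5):
    """Repeat the cycle until Claude answers without requesting a tool."""
    messages = [{"role": "user", "content": [{"text": question}]}]
    for _ in range(max_turns):
        text, parts = chat(messages, tools=tools)  # schemas go with every call
        messages.append({"role": "assistant", "content": parts})
        if not any("toolUse" in part for part in parts):
            return text, messages  # no tool requests left: this is the answer
        messages.append({"role": "user", "content": run_tools(parts)})
    raise RuntimeError("No final answer within max_turns")


scripted_chat = make_scripted_chat(
    [
        [{"toolUse": {"toolUseId": "id_1", "name": "get_current_datetime", "input": {}}}],
        [{"text": "The current date and time is 2025-04-03, 12:54:00."}],
    ]
)
schemas = [{"name": "get_current_datetime"}]  # placeholder schema
answer, history = run_conversation(
    scripted_chat, fixed_run_tools, "What time is it?", schemas
)
print([m["role"] for m in history])  # ['user', 'assistant', 'user', 'assistant']
```

Looping instead of making exactly two calls covers the case where Claude responds to a tool result with another tool request.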