When you build a chat interface on an AI model, users expect text to appear immediately rather than waiting 10-30 seconds for a complete response. The converse_stream method solves this by streaming text as it's generated, so users can start reading while the model is still writing.

How Streaming Works

Instead of waiting for the entire response to be generated, streaming sends back pieces of text as soon as they're available. Here's how the flow changes:

[Figure: Claude returns an initial response, then the events "You can", "host a", and "Postgres", which our server passes to the chat app.]

When you call converse_stream, you immediately get back an initial response that contains a stream object. This stream is a generator that yields events as the model generates text. Each event contains a small chunk of the overall response.
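
To see why this helps, here's a minimal sketch that needs no API call. The fake_stream function and its 0.05-second delay are hypothetical stand-ins for a real stream; the sketch only records when each chunk becomes available.

```python
import time


def fake_stream(chunks, delay=0.05):
    """Hypothetical stand-in for a model stream: yields one chunk at a time."""
    for chunk in chunks:
        time.sleep(delay)  # Assumed delay, simulating generation time
        yield chunk


chunks = ["You can", " host a", " Postgres"]

start = time.perf_counter()
arrivals = []
for chunk in fake_stream(chunks):
    # Record each chunk with the seconds elapsed when it arrived
    arrivals.append((chunk, time.perf_counter() - start))

time_to_first = arrivals[0][1]  # When a streaming UI can show something
time_to_last = arrivals[-1][1]  # When a non-streaming UI could show anything
print(f"first chunk: {time_to_first:.2f}s, full text: {time_to_last:.2f}s")
```

Streaming doesn't shorten the total generation time. It shortens the wait before the user sees the first words.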

Basic Implementation

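Here's how to use converse_stream in your code. This sketch assumes a boto3 Bedrock Runtime client, a placeholder model ID, and a minimal version of the add_user_message helper:

python
import boto3
client = boto3.client("bedrock-runtime")  # Assumes AWS credentials and region are configured
model_id = "your-model-id"  # Placeholder: use a model ID you have access to

def add_user_message(messages, text):  # Assumed minimal version of the helper
    messages.append({"role": "user", "content": [{"text": text}]})

messages = []
add_user_message(messages, "Write a 1 sentence description of a fake database")
response = client.converse_stream(messages=messages, modelId=model_id)
for event in response["stream"]:  # Each event arrives as the model generates it
    print(event)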

This prints each event as it arrives, so you'll see the response come in chunks rather than all at once.

Understanding Stream Events

The stream yields several types of events, each serving a different purpose:

[Figure: Table of the six event types and their purposes, such as contentBlockStart for a new block, alongside Claude yielding text chunk events.]

For basic text generation, you only need to care about contentBlockDelta events. These contain the actual generated text chunks that you want to display to users.

[Figure: Notebook output showing a messageStart event, then contentBlockDelta events with text such as "The" and "XenonLin".]

The events always arrive in a predictable order: messageStart, multiple contentBlockDelta events containing your text, then contentBlockStop, messageStop, and finally metadata.
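
You can check this order on your own streams. The sketch below assumes each event is a dictionary whose single top-level key names the event type. The event_sequence helper is hypothetical, and the sample events are hand-written, simplified payloads rather than captured output.

```python
from itertools import groupby

# Hand-written sample events (assumed, simplified payloads)
events = [
    {"messageStart": {"role": "assistant"}},
    {"contentBlockDelta": {"delta": {"text": "The"}, "contentBlockIndex": 0}},
    {"contentBlockDelta": {"delta": {"text": " XenonLin"}, "contentBlockIndex": 0}},
    {"contentBlockStop": {"contentBlockIndex": 0}},
    {"messageStop": {"stopReason": "end_turn"}},
    {"metadata": {"usage": {}, "metrics": {}}},
]


def event_sequence(stream):
    """Hypothetical helper: list event types, collapsing consecutive repeats."""
    names = (next(iter(event)) for event in stream)  # The key is the event type
    return [name for name, _ in groupby(names)]


print(event_sequence(events))
# ['messageStart', 'contentBlockDelta', 'contentBlockStop', 'messageStop', 'metadata']
```

Passing response["stream"] in place of the sample list should work the same way, but it uses up the stream.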

Extracting the Text

To get just the generated text from each chunk, filter for contentBlockDelta events and extract the text:

python
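# A stream can be consumed only once, so request a new one
response = client.converse_stream(messages=messages, modelId=model_id)

text = ""
for event in response["stream"]:
    if "contentBlockDelta" in event:
        # Non-text deltas (such as tool use input) have no "text" key
        chunk = event["contentBlockDelta"]["delta"].get("text", "")
        print(chunk, end="", flush=True)
        text += chunk

print("\n\nTotal Message:\n" + text)

The end="" argument removes the newline that Python's print function adds by default, so the chunks join into continuous text. The flush=True argument writes each chunk to the screen immediately instead of leaving it in the output buffer.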
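
If you stream in more than one place, one option is to wrap the loop in a reusable function. In this sketch, collect_stream, its on_chunk callback, and the sample events are hypothetical. It also assumes the messageStop event carries a stopReason field, which tells you whether the text finished or was cut off.

```python
def collect_stream(stream, on_chunk):
    """Hypothetical helper: forward text chunks, then return (text, stop_reason)."""
    parts = []
    stop_reason = None
    for event in stream:
        if "contentBlockDelta" in event:
            chunk = event["contentBlockDelta"]["delta"].get("text")
            if chunk:  # Skip deltas that carry no text
                on_chunk(chunk)
                parts.append(chunk)
        elif "messageStop" in event:
            # Assumed field: why the model stopped generating
            stop_reason = event["messageStop"].get("stopReason")
    return "".join(parts), stop_reason


# Hand-written sample events standing in for response["stream"]
sample = [
    {"messageStart": {"role": "assistant"}},
    {"contentBlockDelta": {"delta": {"text": "You can"}}},
    {"contentBlockDelta": {"delta": {"text": " host a"}}},
    {"contentBlockStop": {}},
    {"messageStop": {"stopReason": "max_tokens"}},
]

full_text, stop_reason = collect_stream(
    sample, lambda chunk: print(chunk, end="", flush=True)
)
if stop_reason == "max_tokens":
    print("\n(The response was cut off at the token limit.)")
```

Because the callback decides what happens to each chunk, the same function can print to a terminal or feed a web response.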

Practical Applications

In a real application, instead of printing each chunk, you'd typically:

  • Send each chunk to your frontend via WebSockets or Server-Sent Events
  • Update the UI to display the growing response in real time
  • Store the complete message once streaming finishes
  • Handle any errors that might occur during streaming
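
The server-side steps above might look like the following sketch, which formats chunks as Server-Sent Events. The function names, the event names (chunk, done, stream_error), the save_message callback, and StreamError are all hypothetical. With boto3, you would likely catch botocore.exceptions.EventStreamError instead of StreamError.

```python
import json


class StreamError(Exception):
    """Hypothetical stand-in for the error your client raises mid-stream."""


def sse_frame(name, payload):
    """Format one Server-Sent Events message; a blank line ends the message."""
    return f"event: {name}\ndata: {json.dumps(payload)}\n\n"


def stream_to_sse(stream, save_message):
    """Yield SSE frames for each text chunk, saving the text only on success."""
    parts = []
    try:
        for event in stream:
            if "contentBlockDelta" in event:
                chunk = event["contentBlockDelta"]["delta"].get("text")
                if chunk:
                    parts.append(chunk)
                    yield sse_frame("chunk", {"text": chunk})
    except StreamError:
        # Tell the frontend the stream failed and skip saving the partial text
        yield sse_frame("stream_error", {"message": "Generation was interrupted"})
        return
    save_message("".join(parts))
    yield sse_frame("done", {})


# Hand-written sample events standing in for response["stream"]
sample = [
    {"contentBlockDelta": {"delta": {"text": "You can"}}},
    {"contentBlockDelta": {"delta": {"text": " host a"}}},
]
saved = []
frames = list(stream_to_sse(sample, saved.append))
print("".join(frames), end="")
```

Encoding each chunk as JSON escapes any newlines in the text, which would otherwise break the SSE framing. Your web framework would send these frames with the text/event-stream content type.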

This streaming approach transforms the user experience from "submit and wait" to "submit and watch the response appear," making your AI-powered applications feel much more responsive and engaging.