When you ask Claude to generate structured data like JSON, Python code, or bulleted lists, you'll often run into the same problem: Claude tries to be helpful and wraps your content in explanatory text, headers, or markdown formatting. That extra commentary gets in the way when you need only the raw data.

[Figure: EventBridge Rule Generator app with the input "Rule to monitor EC2 instances", a Generate button, and clean JSON with a copy button.]

Consider a web app that generates AWS EventBridge rules. Users enter a description, click Generate, and expect clean JSON they can immediately copy and use. If Claude returns the JSON inside a markdown code block surrounded by explanatory text, users can't copy the entire response; they have to manually select just the JSON portion.

The Problem with Default Responses

By default, Claude tends to format structured output like this:

markdown
# EventBridge Rule
```json
{
  "source": ["aws.ec2"],
  "detail-type": ["EC2 Instance State-change Notification"],
  "detail": {"state": ["running"]}
}
```
This rule captures EC2 instance state changes when instances start running or stop.

This format works well for documentation, but it breaks programmatic use: the header, code fences, and trailing sentence mean the response as a whole is not valid JSON.
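
A minimal sketch of the failure, using a shortened, hand-written copy of the response above. The names `FENCE`, `raw_json`, `default_response`, and `is_valid_json` are hypothetical and exist only for this illustration.

```python
import json

FENCE = "`" * 3  # a markdown code fence: three backticks

# Hand-written sample data (assumption), shortened from the rule above
raw_json = '{"source": ["aws.ec2"], "detail": {"state": ["running"]}}'

# The same JSON wrapped in a header, a code block, and a closing sentence
default_response = (
    "# EventBridge Rule\n"
    f"{FENCE}json\n{raw_json}\n{FENCE}\n"
    "This rule captures EC2 instance state changes."
)


def is_valid_json(text: str) -> bool:
    """Hypothetical helper: True if the whole string parses as JSON."""
    try:
        json.loads(text)
    except json.JSONDecodeError:
        return False
    return True


print(is_valid_json(default_response))  # False
print(is_valid_json(raw_json))  # True
```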

The Solution: Assistant Message Prefilling + Stop Sequences

You can combine assistant message prefilling with stop sequences to get only the structured content, with nothing around it. Here's what that looks like in code:

python
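# Assumes add_user_message, add_assistant_message, and chat are defined elsewhere
messages = []
add_user_message(messages, "Generate a very short EventBridge rule as JSON")
# Prefill: start Claude's reply with the opening code fence
add_assistant_message(messages, "```json")

# Stop as soon as Claude writes the closing code fence
text = chat(messages, stop_sequences=["```"])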

This technique works by:

  • Prefilling the assistant message with the opening markdown delimiter
  • Setting a stop sequence to halt generation when Claude tries to close the code block
  • Capturing only the content between these delimiters

[Figure: A stop sequence and a prefilled assistant message that opens a json block make Claude write only the JSON, not a description.]
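
The snippet above relies on three helpers that aren't defined in this section. Here is one possible way to write them, using the Bedrock client's `converse` method as in the rest of this course. The `make_chat` factory is for illustration; your own versions may differ.

```python
def add_user_message(messages: list, text: str) -> None:
    """Append a user turn."""
    messages.append({"role": "user", "content": [{"text": text}]})


def add_assistant_message(messages: list, text: str) -> None:
    """Append an assistant turn.

    When this is the last message, it acts as the prefill.
    """
    messages.append({"role": "assistant", "content": [{"text": text}]})


def make_chat(client, model_id: str):
    """Hypothetical factory: build a chat() bound to a client and model."""

    def chat(messages: list, stop_sequences=None) -> str:
        params = {"modelId": model_id, "messages": messages}
        # Send stopSequences only when the caller provides some
        if stop_sequences:
            params["inferenceConfig"] = {"stopSequences": stop_sequences}
        response = client.converse(**params)
        # Assumes the first content block of the reply is text
        return response["output"]["message"]["content"][0]["text"]

    return chat
```

You could create the helper with `chat = make_chat(client, model_id)`, where `client` is your Bedrock client and `model_id` holds the ID of the model you're using. Passing the client in also makes it easy to substitute a fake one in tests.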

How It Works Behind the Scenes

When Claude receives your request, it treats the prefilled assistant message as the start of its own reply, so it continues as if it had already opened the JSON code block. Instead of adding a header and opening delimiter, Claude goes straight to generating the JSON content.

When Claude finishes the JSON and closes the markdown code block with ```, the stop sequence immediately halts generation. Neither the prefill nor the stop sequence itself is included in the returned text, so you get just the JSON content with no extra formatting.
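
The effect can be approximated locally. This is only a simulation: the API stops while generating, whereas this sketch cuts an already complete string. The function `apply_stop_sequences` and the sample `continuation` are hypothetical.

```python
FENCE = "`" * 3  # a markdown code fence: three backticks


def apply_stop_sequences(continuation: str, stop_sequences: list):
    """Hypothetical simulation: cut the text at the earliest stop sequence.

    Returns the text before the stop sequence and whether one was found.
    """
    positions = [continuation.find(s) for s in stop_sequences if s in continuation]
    if not positions:
        return continuation, False
    return continuation[: min(positions)], True


# Invented sample of what Claude might write after the prefill
continuation = (
    '\n{"source": ["aws.ec2"]}\n' + FENCE + "\nThis rule matches EC2 events."
)

text, stopped = apply_stop_sequences(continuation, [FENCE])
print(repr(text))  # '\n{"source": ["aws.ec2"]}\n'
print(stopped)  # True
```

The closing fence and the sentence after it are gone, while the newlines that surrounded the JSON inside the code block remain.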

Processing the Results

The returned text might have leading or trailing newlines left over from the code block, but these are easy to clean up:

python
import json

# Parse as JSON; raises json.JSONDecodeError if the text is not valid JSON
parsed_data = json.loads(text.strip())

# Or just strip whitespace for other data types
clean_text = text.strip()
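
For the rule generator app, you might wrap parsing and formatting into one step so users always copy consistently indented JSON. A minimal sketch, where `to_copyable_json`, the error message, the indent of 2, and the sample input are all assumptions:

```python
import json


def to_copyable_json(text: str) -> str:
    """Hypothetical helper: validate model output and re-indent it."""
    try:
        data = json.loads(text.strip())
    except json.JSONDecodeError as err:
        # Surface a clear error instead of showing broken JSON to the user
        raise ValueError(f"Model output is not valid JSON: {err}") from err
    return json.dumps(data, indent=2)


# Invented sample of returned text, including the surrounding newlines
sample = '\n{"source": ["aws.ec2"]}\n'
print(to_copyable_json(sample))
```

The error branch is worth keeping: prefilling and stop sequences remove the text around the JSON, but they don't check that the JSON itself is well formed (for example, if the response is cut off by the token limit).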

Beyond JSON

This technique isn't limited to JSON. You can use it for any structured output where you want the content without the explanatory text Claude tends to add:

  • Python code snippets
  • Bulleted lists
  • CSV data
  • Configuration files
  • Any format where clean, copyable output matters
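
As one example from this list, CSV could be handled the same way. In this sketch, the prompt, the `parse_csv` helper, and the sample reply are hypothetical, and no API call is made.

```python
import csv
import io

FENCE = "`" * 3  # a markdown code fence: three backticks

# Hypothetical request: prefill a csv block and stop at the closing fence
messages = [
    {"role": "user", "content": "List two EC2 instance states and meanings as CSV"},
    {"role": "assistant", "content": FENCE + "csv"},
]
stop_sequences = [FENCE]


def parse_csv(text: str) -> list:
    """Hypothetical helper: turn CSV text into one dict per row."""
    # strip() removes the leading newline so the first line is the header
    return list(csv.DictReader(io.StringIO(text.strip())))


# Invented sample of the text Claude might return
sample = "\nstate,meaning\nrunning,Instance is on\nstopped,Instance is off\n"
rows = parse_csv(sample)
print(rows[0]["state"])  # running
```

Stripping matters more here than for JSON, because `csv.DictReader` would otherwise read the blank first line as the header row.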

The key is to identify which delimiters Claude would naturally put around your content type, then prefill the opening delimiter and stop at the closing one. This gives you precise control over the output format by working with Claude's formatting habits rather than against them.
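
One way to make this reusable is a small lookup of delimiter pairs. The `DELIMITERS` table, its keys, the `<doc>` tag, and `build_request` are all assumptions for illustration, so test each pair against your own prompts.

```python
FENCE = "`" * 3  # a markdown code fence: three backticks

# Hypothetical mapping: content type -> (prefill, stop sequence)
DELIMITERS = {
    "json": (FENCE + "json", FENCE),
    "python": (FENCE + "python", FENCE),
    "csv": (FENCE + "csv", FENCE),
    "bullets": (FENCE + "markdown", FENCE),
    # Made-up tag for content that may itself contain code fences
    "markdown_doc": ("<doc>", "</doc>"),
}


def build_request(prompt: str, content_type: str) -> dict:
    """Hypothetical helper: pair the prefill with its stop sequence."""
    opening, closing = DELIMITERS[content_type]
    return {
        "messages": [
            {"role": "user", "content": prompt},
            {"role": "assistant", "content": opening},
        ],
        "stop_sequences": [closing],
    }


request = build_request("Write a short setup guide", "markdown_doc")
print(request["stop_sequences"])  # ['</doc>']
```

Pick a closing delimiter that won't appear inside the content itself. If the output contains its own code fence, a fence stop sequence would end generation too early, which is why the last entry uses a tag instead.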