Structured data with tools

Lesson 30 · 8 min

Earlier in this course, we covered how to get structured output from Claude using message pre-fills and stop sequences. That approach works well and is easy to set up, but tools can give us more reliable output. The tool-based method takes more work to implement, and in exchange it is more consistent when extracting structured data like JSON.

Why Learn Both Approaches?

You might wonder why we didn't just start with tools if they're more reliable. The answer is simple: tools require significantly more setup and add complexity to your code. Having both techniques available gives you flexibility. Sometimes you'll want the quick prompt-based approach, and other times you'll need the reliability that tools provide.

How Tool-Based Structured Output Works

The core concept is straightforward: instead of asking Claude to format its response as JSON, you create a tool whose input parameters match the exact structure of data you want to extract. Claude then "calls" this tool with the extracted data as arguments.

[Figure: A financial_analysis_schema for an analyze_financial_statement tool, with a required integer "balance" and a required array "key_insights".]
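
To make that concrete, here is a minimal sketch of what such a schema might look like. The variable name, tool name, and the two required fields come from the figure; the description strings and the string item type for key_insights are assumptions.

```python
# Sketch of a tool whose input parameters mirror the data we want back.
# Assumed: all description text, and that key_insights holds strings.
financial_analysis_schema = {
    "toolSpec": {
        "name": "analyze_financial_statement",
        "description": "Records the results of analyzing a financial statement",
        "inputSchema": {
            "json": {
                "type": "object",
                "properties": {
                    "balance": {
                        "type": "integer",
                        "description": "The balance shown on the statement",
                    },
                    "key_insights": {
                        "type": "array",
                        "items": {"type": "string"},
                        "description": "Notable findings from the statement",
                    },
                },
                # Both fields are mandatory arguments for the tool call
                "required": ["balance", "key_insights"],
            }
        },
    }
}
```

Notice that no function sits behind this tool. The schema exists only to shape the arguments Claude produces.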

Here's the process:

  1. Write a JSON schema that describes the structure of data you want
  2. Create a tool with that schema as its input specification
  3. Send your data and the tool schema to Claude
  4. Force Claude to use the tool with the toolChoice parameter
  5. Extract the structured data from the tool call arguments
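
Steps 1 through 4 all end up in a single request. Here is a rough sketch, assuming you're calling Claude through the Amazon Bedrock Converse API (whose toolSpec and toolChoice naming matches this lesson). The build_extraction_request helper, the record_balance tool, and the model ID are hypothetical placeholders.

```python
def build_extraction_request(model_id, prompt, tool_schema):
    """Hypothetical helper: assembles a Converse-style request body."""
    tool_name = tool_schema["toolSpec"]["name"]
    return {
        "modelId": model_id,
        # Step 3: send the data as a user message, alongside the tool schema
        "messages": [{"role": "user", "content": [{"text": prompt}]}],
        "toolConfig": {
            "tools": [tool_schema],
            # Step 4: require a call to this specific tool
            "toolChoice": {"tool": {"name": tool_name}},
        },
    }


# Steps 1 and 2: a small, hypothetical tool wrapping a JSON schema
balance_tool = {
    "toolSpec": {
        "name": "record_balance",
        "description": "Records the balance from a statement",
        "inputSchema": {
            "json": {
                "type": "object",
                "properties": {"balance": {"type": "integer"}},
                "required": ["balance"],
            }
        },
    }
}

# "your-model-id" is a placeholder, not a real model identifier
request = build_extraction_request(
    "your-model-id", "Find the balance in this statement: ...", balance_tool
)
```

Under that assumption, you would send it with client.converse(**request), where client is a boto3 bedrock-runtime client. Reading the tool name from the schema keeps tools and toolChoice from drifting out of sync.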

[Figure: Our server sends Claude a prompt to analyze a financial statement and call the financial_analysis tool, along with the tool's schema.]

The flow looks like this: your server sends a prompt asking Claude to analyze data and call a specific tool. Claude responds with a tool use message containing the extracted JSON data. At that point, you take the data and end the conversation. Because the arguments are what you wanted, you don't need to run a function or send a tool result back to Claude.
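
Taking the data means finding the tool use block in Claude's message. A minimal sketch, assuming the message follows the Bedrock Converse shape (a content list whose tool calls appear under a toolUse key). The extract_tool_input helper is hypothetical, and the sample message is made up for illustration.

```python
def extract_tool_input(message, tool_name):
    """Hypothetical helper: returns the arguments of the first matching tool call."""
    for block in message["content"]:
        # Text blocks have no "toolUse" key, so they are skipped
        tool_use = block.get("toolUse")
        if tool_use and tool_use["name"] == tool_name:
            return tool_use["input"]
    raise ValueError(f"No call to {tool_name} found in the message")


# Made-up assistant message in the assumed Converse format
sample_message = {
    "role": "assistant",
    "content": [
        {
            "toolUse": {
                "toolUseId": "example-id",
                "name": "financial_analysis",
                "input": {"balance": 1200, "key_insights": ["Example insight"]},
            }
        }
    ],
}

data = extract_tool_input(sample_message, "financial_analysis")
print(data["balance"])  # 1200
```

Searching by name, rather than grabbing the first content block, keeps the code working if the message also contains text.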

Controlling Tool Usage

When using tools for structured output, you want to guarantee that Claude uses your extraction tool. The toolChoice parameter gives you three options:

  • {"toolChoice": {"auto": {}}} - Model decides if it needs to use a tool (default)
  • {"toolChoice": {"any": {}}} - Model must use a tool, but can choose which one
  • {"toolChoice": {"tool": {"name": "tool-name"}}} - Model must use the specified tool

[Figure: Notebook cell asking Claude for a one-paragraph scholarly article with a title and author name, and the long text reply.]

For structured output, you'll almost always want the third option to ensure Claude uses your extraction tool.
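
The three options are easy to wrap behind a single string argument. Here is one possible sketch; build_tool_choice is a hypothetical helper, and it assumes none of your tools are named "auto" or "any".

```python
def build_tool_choice(choice="auto"):
    """Hypothetical helper: maps a short string to a toolChoice value."""
    if choice in ("auto", "any"):
        # Built-in modes take an empty object
        return {choice: {}}
    # Assumption: any other string is the name of a tool to force
    return {"tool": {"name": choice}}


print(build_tool_choice())             # {'auto': {}}
print(build_tool_choice("any"))        # {'any': {}}
print(build_tool_choice("tool-name"))  # {'tool': {'name': 'tool-name'}}
```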

Practical Example

Let's say you want to extract the title, author, and key topics from an article. First, you'd create a tool schema:

python
article_details_schema = {
    "toolSpec": {
        "name": "article_details",
        "description": "Extracts key information from an article",
        "inputSchema": {
            "json": {
                "type": "object",
                "properties": {
                    "title": {
                        "type": "string",
                        "description": "The title of the article"
                    },
                    "author": {
                        "type": "string",
                        "description": "The author's name"
                    },
                    "topics": {
                        "type": "array",
                        "items": {"type": "string"},
                        "description": "List of key topics mentioned"
                    }
                },
                "required": ["title", "author", "topics"]
            }
        }
    }
}

Then you'd call Claude with your data and force it to use the tool. Our chat helper takes the tool name directly as its tool_choice argument, so you don't have to build the nested toolChoice object yourself:

python
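# Assumes the add_user_message and chat helpers are already defined,
# and that article_text holds the article you want to analyze
messages = []
add_user_message(messages, f"""
Analyze the article below and extract key data. Then call the article_details tool.

<article_text>
{article_text}
</article_text>
""")

# Passing the tool name forces Claude to call article_details
result = chat(messages, tools=[article_details_schema], tool_choice="article_details")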

Claude will respond with a tool use message whose arguments follow the schema you specified. Those arguments are your structured JSON data, ready to use in your application.
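
One way to put that data to work is to load it into a typed object. This sketch assumes you've already pulled the tool call arguments out of the response as a dict; the ArticleDetails class is hypothetical and the sample values are made up.

```python
from dataclasses import dataclass


@dataclass
class ArticleDetails:
    """Hypothetical container mirroring the article_details schema."""

    title: str
    author: str
    topics: list

    @classmethod
    def from_tool_input(cls, tool_input):
        # Indexing by key raises KeyError if a required field is missing
        return cls(
            title=tool_input["title"],
            author=tool_input["author"],
            topics=list(tool_input["topics"]),
        )


# Made-up arguments standing in for a real tool call
tool_input = {
    "title": "Example Title",
    "author": "Example Author",
    "topics": ["topic one", "topic two"],
}

article = ArticleDetails.from_tool_input(tool_input)
print(article.topics)  # ['topic one', 'topic two']
```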

Key Benefits

  • More reliable than prompt-based extraction
  • Guaranteed structure matching your schema
  • No need for message pre-fills or stop sequences
  • Built-in validation through the tool schema
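
It can still be worth checking the arguments on your side before trusting them. Here is a deliberately small sketch that checks only required fields and top-level types against the schema; find_schema_errors is a hypothetical helper, not a full JSON Schema validator, and the sample data is made up.

```python
# Maps JSON Schema type names to the Python types produced by JSON parsing
JSON_TYPES = {
    "string": str,
    "integer": int,
    "number": (int, float),
    "boolean": bool,
    "array": list,
    "object": dict,
}


def find_schema_errors(data, schema):
    """Hypothetical helper: checks required fields and top-level types only."""
    errors = [
        f"missing required field: {name}"
        for name in schema.get("required", [])
        if name not in data
    ]
    for name, spec in schema.get("properties", {}).items():
        if name not in data:
            continue
        value, expected = data[name], spec["type"]
        # bool is a subclass of int in Python, so reject it for non-boolean fields
        stray_bool = isinstance(value, bool) and expected != "boolean"
        if stray_bool or not isinstance(value, JSON_TYPES[expected]):
            errors.append(f"{name}: expected {expected}")
    return errors


# Trimmed copy of the article_details input schema
schema = {
    "type": "object",
    "properties": {
        "title": {"type": "string"},
        "author": {"type": "string"},
        "topics": {"type": "array", "items": {"type": "string"}},
    },
    "required": ["title", "author", "topics"],
}

# Made-up arguments with a missing author and a wrongly typed topics field
errors = find_schema_errors({"title": "Example", "topics": "tools"}, schema)
print(errors)  # ['missing required field: author', 'topics: expected array']
```

For nested schemas, a dedicated library such as jsonschema is likely a better fit than hand-written checks.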

The main tradeoff is complexity: you need to write detailed schemas and parse tool use responses. But when you need consistent, reliable structured output, tools are the way to go.