When building AI chatbots for specific use cases, you need a way to control how the AI responds. System prompts are the key to transforming a general-purpose AI into a specialized assistant that follows specific guidelines and stays on topic.

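For example, suppose an AWS support chatbot is asked how to host a Postgres database. Its responses should cover Postgres hosting on AWS, setup steps, and related AWS services, and should avoid competitors and non-cloud topics.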

The Problem with User-Level Instructions

You might think the solution is to include all your requirements in the user message itself, for example by telling the AI in each conversation to "mention AWS services" and "don't mention competitors." This approach has serious limitations:

  • You'd need to anticipate every possible question and edge case
  • The instruction list becomes unwieldy and repetitive
  • Users see all the internal instructions, making conversations cluttered
  • Requirements change based on the specific question being asked

[Figure: Option 1 puts the requirements in the user message as "DO" and "DON'T" lists of AWS rules, followed by the user's question.]
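
To make the drawbacks concrete, here is a minimal sketch of Option 1. The rule wording, the DO_RULES and DONT_RULES lists, and the build_user_message helper are hypothetical names chosen for illustration; the message uses the role/content shape that converse accepts.

```python
# Hypothetical rule lists; the wording is illustrative only.
DO_RULES = ["Mention relevant AWS services", "Include setup steps"]
DONT_RULES = ["Mention competitors", "Discuss non-cloud topics"]


def build_user_message(question):
    """Hypothetical helper: prepend both rule lists to the user's question."""
    lines = ["DO:"]
    lines += [f"- {rule}" for rule in DO_RULES]
    lines.append("DON'T:")
    lines += [f"- {rule}" for rule in DONT_RULES]
    lines += ["", question]  # blank line, then the actual question
    return {"role": "user", "content": [{"text": "\n".join(lines)}]}


message = build_user_message("How do I host a Postgres database?")
print(message["content"][0]["text"])
```

Even with only four rules, the question is one line out of eight, and every new edge case makes the lists longer.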

System Prompts: A Better Approach

System prompts solve this problem by giving Claude a role to play. Instead of listing specific do's and don'ts, you tell Claude to act like a particular type of professional, and it answers the way that person naturally would.

[Figure: Option 2 provides a role via a system prompt, listing its benefits alongside the AWS cloud support specialist code.]

System prompts provide several key benefits:

  • Claude gets guidance on how to respond consistently
  • The AI adopts the mindset and constraints of the specified role
  • Responses stay focused and on-brand automatically
  • You don't need to anticipate every possible scenario

Implementing System Prompts

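To add a system prompt to your Claude conversation, pass it as the system parameter of the converse function. The snippet assumes a boto3 client with AWS credentials and a region already configured, and the model_id value is a placeholder:

```python
import boto3

client = boto3.client("bedrock-runtime")  # assumes credentials and region are configured
model_id = "YOUR_MODEL_ID"  # placeholder: use a Claude model ID enabled in your account
messages = [
    {"role": "user", "content": [{"text": "How do I host a Postgres database?"}]}
]

system_prompt = """
You are an AWS cloud support specialist. Your job is to answer user queries related
to cloud hosting services on AWS.
"""

response = client.converse(
    modelId=model_id,
    messages=messages,
    system=[{"text": system_prompt}],  # top-level parameter, separate from messages
)
```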

The system prompt gets passed as a list containing a dictionary with a "text" key. This tells Claude what role to adopt before it sees any user messages.
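
Because system is a list, it can hold more than one text block. The sketch below builds a request dictionary without calling Bedrock, so you can inspect its shape. The to_system_blocks helper, the extra guideline, and the model ID are hypothetical.

```python
def to_system_blocks(*texts):
    """Hypothetical helper: wrap each string in a {"text": ...} block."""
    # strip() removes the leading and trailing newlines of triple-quoted strings.
    return [{"text": text.strip()} for text in texts]


role = """
You are an AWS cloud support specialist.
"""
guideline = "Include setup steps where they apply."  # hypothetical extra instruction

request = {
    "modelId": "YOUR_MODEL_ID",  # placeholder
    "system": to_system_blocks(role, guideline),
    # The user message carries only the question, with no instructions mixed in.
    "messages": [
        {"role": "user", "content": [{"text": "How do I host a Postgres database?"}]}
    ],
}

print(len(request["system"]))  # 2
```

You would send it with client.converse(**request).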

Building a Flexible Chat Function

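Here's a reusable chat function that makes the system prompt optional. It relies on the same client and model_id variables as the previous example:

```python
def chat(messages, system=None):
    params = {"modelId": model_id, "messages": messages}

    # Skip the parameter when system is None or an empty string
    if system:
        params["system"] = [{"text": system}]

    response = client.converse(**params)

    # Return the text of the first content block in the reply
    return response["output"]["message"]["content"][0]["text"]
```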

With this function, the system prompt is optional. When you don't provide one (or pass an empty string), the system parameter is left out of the request and Claude uses its default behavior. When you include one, Claude adopts that specific role.
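
One way to check what chat actually sends, without calling Bedrock, is to swap in a stand-in client. In this sketch, FakeClient is a hypothetical stub that records each request and returns a canned reply in the shape chat reads; the model ID is a placeholder.

```python
class FakeClient:
    """Hypothetical stand-in for the Bedrock client; makes no network calls."""

    def __init__(self):
        self.calls = []

    def converse(self, **params):
        self.calls.append(params)  # record the request for inspection
        reply = {"role": "assistant", "content": [{"text": "stub reply"}]}
        return {"output": {"message": reply}}


client = FakeClient()
model_id = "YOUR_MODEL_ID"  # placeholder


def chat(messages, system=None):
    params = {"modelId": model_id, "messages": messages}
    if system:
        params["system"] = [{"text": system}]
    response = client.converse(**params)
    return response["output"]["message"]["content"][0]["text"]


messages = [{"role": "user", "content": [{"text": "Hello"}]}]
for system in (None, "", "You are an AWS cloud support specialist."):
    chat(messages, system=system)

# Which of the three requests included a system parameter?
sent_system = ["system" in call for call in client.calls]
print(sent_system)  # [False, False, True]
```

Testing for truthiness rather than comparing against None means an empty string is dropped instead of being sent as an empty system block.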

System Prompts in Action

The difference is immediately apparent when you test the same question with and without a system prompt. Ask "How do I host a Postgres database?" without a system prompt, and you'll get a comprehensive answer covering multiple cloud providers and self-hosting options.

[Figure: Notebook chat function whose triple-quoted system_prompt is still empty, and a converse call with no system parameter.]

With an AWS support specialist system prompt, the response focuses on AWS solutions like RDS, Aurora, and EC2-based deployments. It doesn't mention competitors, and it includes AWS-specific setup steps.
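
If you want more than a visual comparison, a rough keyword check can show which providers each answer names. This is a minimal sketch: find_mentions and the competitor list are hypothetical, and the two sample answers are hand-written stand-ins rather than real model output.

```python
import re

AWS_TERMS = ["RDS", "Aurora", "EC2"]
COMPETITOR_TERMS = ["Azure", "Google Cloud"]  # hypothetical, non-exhaustive list


def find_mentions(text, terms):
    """Hypothetical helper: return the terms found as whole words, ignoring case."""
    return [
        term
        for term in terms
        if re.search(rf"\b{re.escape(term)}\b", text, re.IGNORECASE)
    ]


# Hand-written samples standing in for replies from chat().
without_system = "You could use Amazon RDS, Azure, Google Cloud, or your own server."
with_system = "Use Amazon RDS or Aurora, or run Postgres yourself on EC2."

print(find_mentions(without_system, COMPETITOR_TERMS))  # ['Azure', 'Google Cloud']
print(find_mentions(with_system, COMPETITOR_TERMS))     # []
print(find_mentions(with_system, AWS_TERMS))            # ['RDS', 'Aurora', 'EC2']
```

To run the real comparison, replace the samples with chat(messages) and chat(messages, system=system_prompt).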

Even more impressive is how system prompts handle off-topic questions. Ask for a bread recipe with the AWS specialist prompt active, and Claude politely declines while staying in character:

[Figure: Notebook chat function with the AWS cloud support specialist system prompt, then a call asking "Give me a bread recipe".]

Important Technical Details

When working with system prompts, keep these requirements in mind:

  • System prompts cannot be empty strings; they must contain at least one character
  • The system parameter expects a list of dictionaries with "text" keys
  • System prompts are processed before any user messages in the conversation
  • You can change the top-level system value between requests, but within a request it applies to the entire messages list
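
The first two requirements can be checked locally before a request is sent. The validate_system function below is a hypothetical helper, and it assumes you only use plain text blocks in the system list.

```python
def validate_system(system):
    """Hypothetical pre-flight check; assumes text-only system blocks."""
    if not isinstance(system, list):
        raise TypeError("system must be a list of dictionaries")
    for index, block in enumerate(system):
        text = block.get("text") if isinstance(block, dict) else None
        if not isinstance(text, str):
            raise TypeError(f"system[{index}] needs a string 'text' key")
        if not text:
            raise ValueError(f"system[{index}] text cannot be empty")
    return system


candidates = [
    [{"text": "You are an AWS cloud support specialist."}],  # valid
    [{"text": ""}],                                          # empty string
    "You are an AWS cloud support specialist.",              # bare string, not a list
]

results = []
for candidate in candidates:
    try:
        validate_system(candidate)
        results.append("ok")
    except (TypeError, ValueError) as error:
        results.append(type(error).__name__)

print(results)  # ['ok', 'ValueError', 'TypeError']
```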

If you've worked with Anthropic's Claude API directly, you might know that some Claude models support mid-conversation system messages, where you add a message with the system role to the messages array instead of changing the top-level field. That feature isn't available on Amazon Bedrock. In this course, you'll always set system instructions through the top-level system parameter on each converse call.
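
Here is a minimal sketch of changing instructions in the middle of a conversation using only the top-level parameter. The build_request helper, the second prompt's wording, the follow-up question, the assistant reply, and the model ID are all hypothetical.

```python
def build_request(messages, system):
    """Hypothetical helper: assemble the keyword arguments for one converse call."""
    return {
        "modelId": "YOUR_MODEL_ID",  # placeholder
        "messages": list(messages),  # copy, so later appends don't alter this request
        "system": [{"text": system}],
    }


def text_message(role, text):
    """Hypothetical helper: build one message with a single text block."""
    return {"role": role, "content": [{"text": text}]}


support = "You are an AWS cloud support specialist."
concise = support + " Keep answers under three sentences."  # hypothetical tweak

messages = [text_message("user", "How do I host a Postgres database?")]
first = build_request(messages, support)

messages.append(text_message("assistant", "(reply from the first call)"))
messages.append(text_message("user", "Which option needs the least maintenance?"))
second = build_request(messages, concise)  # new system value, same history

roles = [message["role"] for message in second["messages"]]
print(roles)  # ['user', 'assistant', 'user']
```

The history holds only user and assistant turns. The second request carries only the new system text, so Claude reads the earlier turns under it as well.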

System prompts give you powerful control over AI behavior without complex rule systems. By assigning Claude a specific professional role, you get consistent, appropriate responses that naturally follow the constraints and expertise of that role.