Temperature is a parameter that controls how predictable or varied Claude's responses are. Matching it to the task helps you get consistent output where you need precision and diverse output where you need ideas.

How Claude Generates Text

Before looking at temperature, it helps to understand how Claude generates text. When you send Claude a prompt like "What do you think?", generation goes through three phases:

  • Tokenization: Breaking your input into smaller chunks called tokens
  • Prediction: Calculating probabilities for possible next tokens
  • Sampling: Selecting a token based on those probabilities

[Diagram: next-token probabilities. "about" 0.3; "would" 0.2; "of", "is", and "when" 0.1 each; "makes" and "we" 0.05 each.]

The diagram above shows how Claude might assign probabilities to candidate next tokens: "about" has a 30% chance, "would" has 20%, and so on. Prediction and sampling repeat for each new token until the response is complete.

[Bar chart: the same token probabilities. "about" 30%; "would" 20%; "of", "is", and "when" 10% each; "makes" and "we" 5% each.]
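The sampling phase can be sketched as a weighted random draw over the probabilities in the chart. This is a toy illustration rather than Claude's actual sampler, and the names NEXT_TOKEN_PROBS and sample_token are hypothetical.

```python
import random
from collections import Counter

# Values from the chart. They sum to 0.9, so they act as relative weights here.
NEXT_TOKEN_PROBS = {
    "about": 0.30, "would": 0.20, "of": 0.10, "is": 0.10,
    "when": 0.10, "makes": 0.05, "we": 0.05,
}


def sample_token(probs, rng):
    """Hypothetical helper: draw one token in proportion to its weight."""
    # random.choices accepts relative weights, so they need not sum to 1.
    return rng.choices(list(probs), weights=list(probs.values()), k=1)[0]


rng = random.Random(0)  # Fixed seed so repeated runs match
draws = Counter(sample_token(NEXT_TOKEN_PROBS, rng) for _ in range(10_000))
print(draws.most_common())
```

Over many draws "about" should come up most often, yet every token appears some of the time. That is why the same prompt can produce different responses.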

What Temperature Does

Temperature is a decimal value between 0 and 1 that reshapes these token probabilities before sampling. Think of it as a creativity dial:

  • Low temperature (near 0): Concentrates probability on the most likely token, so it is almost always selected
  • High temperature (near 1): Spreads probability more evenly across the candidate tokens than a low setting does

[Chart: at low temperature, "about" gets 100% and the other tokens 0%; at high temperature, the seven tokens get 23%, 18%, 15%, 12%, 12%, 11%, and 9%.]

At temperature 0, Claude becomes deterministic - it will always pick the most probable token. At temperature 1, lower-probability tokens have a much better chance of being selected, leading to more creative and varied outputs.

Temperature Ranges and Use Cases

Different tasks call for different temperature settings:

[Diagram: the three temperature ranges listed below, arranged along an arrow from less creative to more creative.]

Low Temperature (0.0 - 0.3)

  • Factual responses
  • Coding assistance
  • Data extraction
  • Content moderation

Medium Temperature (0.4 - 0.7)

  • Summarization
  • Educational content
  • Problem-solving
  • Creative writing with constraints

High Temperature (0.8 - 1.0)

  • Brainstorming
  • Creative writing
  • Marketing content
  • Joke generation
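One way to apply these ranges in an application is a small lookup table. In this sketch the task keys, the starting_temperature helper, and the choice of each range's midpoint as a starting value are all assumptions, not recommended settings.

```python
# Ranges from the lists above, as (lowest, highest) pairs.
LOW, MEDIUM, HIGH = (0.0, 0.3), (0.4, 0.7), (0.8, 1.0)

# Hypothetical task keys, covering a few of the use cases above.
TASK_RANGES = {
    "data_extraction": LOW,
    "coding": LOW,
    "summarization": MEDIUM,
    "problem_solving": MEDIUM,
    "brainstorming": HIGH,
    "marketing": HIGH,
}


def starting_temperature(task):
    """Hypothetical helper: return the midpoint of the task's range."""
    low, high = TASK_RANGES[task]  # Raises KeyError for an unknown task
    return round((low + high) / 2, 2)


print(starting_temperature("data_extraction"))  # 0.15
print(starting_temperature("summarization"))    # 0.55
print(starting_temperature("brainstorming"))    # 0.9
```

Keeping the mapping in one place makes it easier to adjust a value after testing it on your own prompts.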

Setting Temperature in Code

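By default, Claude's temperature is 1.0, the top of the range. You can override this by adding temperature to your inference configuration. The setup lines assume an Amazon Bedrock Runtime client created with boto3 and a hypothetical MODEL_ID environment variable:

python
import os

import boto3

# Assumption: region and credentials come from your AWS configuration
client = boto3.client("bedrock-runtime")
model_id = os.environ["MODEL_ID"]  # Hypothetical variable holding your model ID


def chat(messages, system=None, temperature=1.0):
    params = {
        "modelId": model_id,
        "messages": messages,
        "inferenceConfig": {"temperature": temperature},
    }

    if system:
        # The system prompt is passed as a list of text blocks
        params["system"] = [{"text": system}]

    response = client.converse(**params)
    # Return the text of the first content block in the reply
    return response["output"]["message"]["content"][0]["text"]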
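Because temperature must stay between 0 and 1, you might check it before sending a request. This sketch moves the request-building step into a hypothetical build_params helper that runs without calling the model. The model ID is a placeholder, and the message shape (a role plus a list of text blocks) is assumed to match what converse accepts.

```python
def build_params(model_id, messages, system=None, temperature=1.0):
    """Hypothetical helper: build the keyword arguments for converse."""
    if not 0.0 <= temperature <= 1.0:
        raise ValueError(f"temperature must be between 0 and 1, got {temperature}")

    params = {
        "modelId": model_id,
        "messages": messages,
        "inferenceConfig": {"temperature": temperature},
    }
    if system:
        params["system"] = [{"text": system}]
    return params


# Assumed message shape: a role and a list of text blocks.
messages = [{"role": "user", "content": [{"text": "Suggest a movie idea."}]}]

# "your-model-id" is a placeholder, not a real model ID.
params = build_params("your-model-id", messages, temperature=0.0)
print(params["inferenceConfig"])  # {'temperature': 0.0}
```

The resulting dictionary can be passed along with client.converse(**params), and an out-of-range value fails locally with a clear message.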

Temperature in Practice

Here's a practical example using movie idea generation. At the default temperature (1.0), you might get a creative response like this:

"A reclusive origami master discovers her intricate paper creations come to life at night, leading her on a magical journey to save their miniature world from a mysterious shadow creature threatening to unfold their existence."

With temperature set to 0.0, the same prompt tends to produce a more predictable response:

"A time-traveling archaeologist must prevent ancient artifacts from being stolen by a tech billionaire who's using them to build a doomsday device that harnesses their forgotten power."

Running the low-temperature version multiple times will produce very similar responses, often with repeated themes like "time-traveling historian" or "time-traveling archaeologist."
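To check this for yourself, you could run the same prompt repeatedly and count how often each opening phrase recurs. In this sketch, tally_openings is a hypothetical helper and fake_chat is a made-up stand-in for the chat function, so its output only mimics the pattern and is not real model behavior.

```python
import random
from collections import Counter


def tally_openings(chat_fn, prompt, temperature, runs=20, words=3):
    """Hypothetical helper: count responses by their first few words."""
    messages = [{"role": "user", "content": [{"text": prompt}]}]
    replies = (chat_fn(messages, temperature=temperature) for _ in range(runs))
    return Counter(" ".join(reply.split()[:words]) for reply in replies)


rng = random.Random(0)  # Fixed seed so repeated runs match
IDEAS = [
    "A time-traveling archaeologist guards ancient artifacts.",
    "A time-traveling historian guards ancient artifacts.",
    "A reclusive origami master sees her creations come to life.",
]


def fake_chat(messages, temperature=1.0):
    """Made-up stand-in: fixed reply at 0, random reply otherwise."""
    return IDEAS[0] if temperature == 0 else rng.choice(IDEAS)


low = tally_openings(fake_chat, "Suggest a movie idea.", temperature=0.0)
high = tally_openings(fake_chat, "Suggest a movie idea.", temperature=1.0)
print(low.most_common())  # [('A time-traveling archaeologist', 20)]
print(high.most_common())
```

Passing chat in place of fake_chat runs the same comparison against the model. Counting opening words instead of full responses groups replies that share a theme but differ later in the text.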

Key Takeaways

Temperature controls how much variety appears in Claude's responses. Use lower temperatures when you need consistent, focused answers, and higher temperatures when you want creative, varied output. The default of 1.0 sits at the top of the range, so consider lowering it for tasks that require precision and consistency.