Download report.zip from the Downloads section at the end of this lesson, unzip it, and put report.md in the same folder as your code. The notebooks for this course aren't available here.

Text chunking is one of the most critical steps in building a RAG (Retrieval-Augmented Generation) pipeline. How you break up your documents determines which pieces of text can be retrieved, so it affects the quality of every answer your system produces. A poor chunking strategy can insert irrelevant context into your prompts and cause your AI to give completely wrong answers.

Figure: One source document, an annual financial report, with an arrow to six boxes labeled "Chunk #1" through "Chunk #6".

Consider this example: you have a document with sections on medical research and software engineering. If you chunk poorly, a user asking "How many bugs did engineers fix this year?" might get information about medical research instead of software engineering, simply because the medical section happened to contain the word "bug" in a different context.

Figure: Output chunks where the medical research section says a "bug" and the software engineering section says "infection vectors".
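The mix-up can be reproduced with a toy retriever. This is a minimal sketch, assuming chunks are ranked by simple word overlap with the question (a stand-in for whatever search your pipeline uses). The two chunk texts and the `words` helper are hypothetical, not taken from report.md.

```python
import re

# Hypothetical chunks modeled on the example, not real report text.
chunks = [
    "Researchers studied XDR-47, a bug that resists common treatments.",
    "The team patched several infection vectors in the billing service.",
]
question = "How many bugs did engineers fix this year?"


def words(text):
    """Hypothetical helper: lowercase words with one trailing 's' removed,
    so that 'bugs' matches 'bug'."""
    tokens = re.findall(r"[a-z]+", text.lower())
    return {t[:-1] if t.endswith("s") else t for t in tokens}


# Assumed scoring: the number of words a chunk shares with the question.
scores = [len(words(question) & words(chunk)) for chunk in chunks]
best = chunks[scores.index(max(scores))]

print(scores)  # [1, 0]
print(best)    # the medical research chunk
```

The medical chunk wins on the single shared word "bug", while the chunk that actually covers engineering work scores zero.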

This is why chunking strategy matters so much. The goal is to create chunks that are semantically coherent (each one stays on a single topic) and that still provide useful context when retrieved on their own.

Figure: The user's question and a chunk of the document calling XDR-47 a "bug" go into the prompt's user_question and report tags.
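A rough sketch of that prompt assembly step shows why a bad chunk is so damaging. The `user_question` and `report` tag names come from the figure; the `build_prompt` function, the instruction line, and the chunk text are assumptions made for illustration.

```python
def build_prompt(user_question, chunk):
    """Hypothetical helper: wrap the question and one retrieved chunk in tags."""
    # The instruction wording is an assumption, not the course's prompt.
    return (
        "Answer the user's question using the report excerpt.\n\n"
        f"<user_question>\n{user_question}\n</user_question>\n\n"
        f"<report>\n{chunk}\n</report>"
    )


prompt = build_prompt(
    "How many bugs did engineers fix this year?",
    "Researchers studied XDR-47, a bug that resists common treatments.",  # hypothetical chunk
)
print(prompt)
```

In a setup like this, the retrieved chunk is the only part of the document the model sees, so it has nothing else to correct the mistake with.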

Three Main Chunking Strategies

Figure: Size-based adds overlap for context, structure-based needs a known structure, and semantic-based is costly but more relevant.

There are three primary approaches to dividing text into chunks:

  • Size-based: Divide text into strings of equal length
  • Structure-based: Split based on document structure (headers, paragraphs, sections)
  • Semantic-based: Group related sentences or sections using NLP techniques
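Semantic-based chunking is the least obvious of the three, so here is one possible sketch of the idea: start a new chunk whenever a sentence is not similar enough to the one before it. It swaps in word-count vectors for a real embedding model so it runs without dependencies. The function names, the `threshold` value, and the sample sentences are all hypothetical.

```python
import math
import re
from collections import Counter


def embed(sentence):
    """Hypothetical stand-in for an embedding model: a word-count vector."""
    return Counter(re.findall(r"[a-z]+", sentence.lower()))


def cosine(a, b):
    """Cosine similarity between two word-count vectors."""
    dot = sum(a[word] * b[word] for word in a)
    norm_a = math.sqrt(sum(v * v for v in a.values()))
    norm_b = math.sqrt(sum(v * v for v in b.values()))
    return dot / (norm_a * norm_b) if norm_a and norm_b else 0.0


def chunk_by_similarity(sentences, threshold=0.2):  # threshold is an assumed value
    groups = []
    previous = None
    for sentence in sentences:
        vector = embed(sentence)
        if previous is not None and cosine(previous, vector) >= threshold:
            groups[-1].append(sentence)  # similar enough: extend the current chunk
        else:
            groups.append([sentence])    # similarity dropped: start a new chunk
        previous = vector
    return [" ".join(group) for group in groups]


sentences = [
    "Patients received the trial vaccine.",
    "The trial vaccine reduced infections.",
    "Engineers shipped a new release.",
    "Engineers patched that release twice.",
]
semantic_chunks = chunk_by_similarity(sentences)
print(len(semantic_chunks))  # 2
```

With a real embedding model, every sentence has to be embedded before any chunk is formed, which is where the extra cost comes from.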

Size-Based Chunking

Size-based chunking is the most straightforward approach. You simply divide your document into chunks of roughly equal character or word count. It's easy to implement and works reliably across different document types.

Figure: A 325-character document split into 3 chunks of about 108 characters, cutting words in two, such as "signific" then "ant".
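The "about 108" comes from 325 = 3 × 108 + 1. A minimal sketch of that split, assuming the leftover characters go to the earliest chunks; `split_evenly` is a hypothetical name and the placeholder text stands in for the real document.

```python
def split_evenly(text, num_chunks):
    """Hypothetical helper: split text into num_chunks near-equal pieces."""
    base, extra = divmod(len(text), num_chunks)
    chunks = []
    start = 0
    for i in range(num_chunks):
        # Assumption: the first `extra` chunks each take one leftover character.
        size = base + (1 if i < extra else 0)
        chunks.append(text[start:start + size])
        start += size
    return chunks


document = "x" * 325  # placeholder for a 325-character document
lengths = [len(chunk) for chunk in split_evenly(document, 3)]
print(lengths)  # [109, 108, 108]
```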

However, this approach has clear downsides:

  • Words and sentences get cut off partway through
  • Chunks lose important context from surrounding text
  • Related content might be split across multiple chunks

Figure: Three size-based chunks cut mid-word: "signific" ends the first, "ant strides" starts the second, and "ng" starts the third.
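You can check how often this happens in your own output. A small sketch, assuming a word is cut whenever one chunk ends and the next begins with a letter or digit; the sample sentence, the chunk size, and `cuts_a_word` are hypothetical.

```python
def cuts_a_word(left, right):
    """Hypothetical check: True if the boundary falls inside a word."""
    return left[-1:].isalnum() and right[:1].isalnum()


text = "We made significant strides in research."  # hypothetical sample
size = 16                                          # assumed chunk size
chunks = [text[i:i + size] for i in range(0, len(text), size)]

# Compare each chunk with the one that follows it.
broken = sum(cuts_a_word(a, b) for a, b in zip(chunks, chunks[1:]))

print(chunks)  # ['We made signific', 'ant strides in r', 'esearch.']
print(broken)  # 2
```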

Adding Overlap

To address the context problem, you can add overlap. Each chunk includes some characters from its neighboring chunks, which provides additional context and reduces the chance that important information is lost at a chunk boundary.

Figure: Overlap widens a chunk in the source document so the output chunk keeps the whole Section 1 and Section 2 headers.

While this creates some duplication, the trade-off is usually worth it for the improved context each chunk receives.
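The duplication is easy to estimate. A minimal sketch, assuming a sliding window where each chunk repeats the last `overlap` characters of the previous one; `overlap_cost` is a hypothetical helper.

```python
import math


def overlap_cost(length, chunk_size, overlap):
    """Hypothetical helper: return (number of chunks, total characters stored).
    Assumes length > 0 and 0 <= overlap < chunk_size."""
    step = chunk_size - overlap  # how far the window advances each time
    num_chunks = max(1, math.ceil((length - overlap) / step))
    # Each boundary between two chunks stores `overlap` characters twice.
    total_chars = length + (num_chunks - 1) * overlap
    return num_chunks, total_chars


print(overlap_cost(325, 150, 0))   # (3, 325)
print(overlap_cost(325, 150, 20))  # (3, 365)
```

For long documents the extra storage approaches overlap / (chunk_size - overlap), or roughly 15% for a size of 150 and an overlap of 20.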

Structure-Based Chunking

When your documents have consistent formatting (like markdown with clear headers), structure-based chunking can produce excellent results. You split on structural elements like headers, creating chunks that align with the document's natural organization.

Figure: Source document split at its markdown headers into three chunks: an opening line, Medical Research, and Software Engineering.

This works beautifully for well-formatted documents but requires guarantees about document structure. It won't work reliably with plain text files or inconsistently formatted documents.
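A quick sketch of both the success and the failure case, assuming headers are markdown lines that start with one to six `#` characters and a space. The function name and sample document are hypothetical.

```python
import re


def split_on_headers(text):
    """Hypothetical helper: split before each markdown header line."""
    # The lookahead keeps each header attached to the section it introduces.
    parts = re.split(r"(?m)^(?=#{1,6} )", text)
    return [part.strip() for part in parts if part.strip()]


markdown = (
    "Annual report.\n"
    "## Medical Research\nTrial results.\n"
    "## Software Engineering\nRelease notes."
)
plain = markdown.replace("## ", "")  # same text with the header markers removed

print(len(split_on_headers(markdown)))  # 3
print(len(split_on_headers(plain)))     # 1
```

Without the markers there is nothing to split on, so the whole document comes back as a single chunk and no error is raised.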

Implementation Examples

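Here are three practical chunking functions you can implement. The first is size-based, the second groups a fixed number of whole sentences, and the third is structure-based: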

Character-Based Chunking

python
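def chunk_by_char(text, chunk_size=150, chunk_overlap=20):
    # An overlap as large as the chunk would stop the window from advancing
    if chunk_overlap >= chunk_size:
        raise ValueError("chunk_overlap must be smaller than chunk_size")

    chunks = []
    start_idx = 0

    while start_idx < len(text):
        end_idx = min(start_idx + chunk_size, len(text))
        chunk_text = text[start_idx:end_idx]
        chunks.append(chunk_text)

        # Step back by the overlap, or stop once the end of the text is reached
        start_idx = (
            end_idx - chunk_overlap if end_idx < len(text) else len(text)
        )

    return chunks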

Sentence-Based Chunking

python
import re

def chunk_by_sentence(text, max_sentences_per_chunk=5, overlap_sentences=1):
    sentences = re.split(r"(?<=[.!?])\s+", text)
    chunks = []
    start_idx = 0
    
    while start_idx < len(sentences):
        end_idx = min(start_idx + max_sentences_per_chunk, len(sentences))
        current_chunk = sentences[start_idx:end_idx]
        chunks.append(" ".join(current_chunk))
        
        start_idx += max_sentences_per_chunk - overlap_sentences
        
        if start_idx < 0:
            start_idx = 0
    
    return chunks

Section-Based Chunking

python
import re

def chunk_by_section(document_text):
    # Split at each level-2 markdown header; the "## " marker itself is removed
    pattern = r"\n## "
    return re.split(pattern, document_text)

Choosing the Right Strategy

Your choice of chunking strategy depends entirely on your specific use case:

  • Character-based: Most reliable fallback, works with any document type
  • Sentence-based: Good balance of context and meaning for prose
  • Section-based: Excellent results when you have structured documents
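The list above can be sketched as a simple fallback chain. The `choose_strategy` function and its thresholds (two headers, three sentence breaks) are assumptions to tune against your own documents, not fixed rules.

```python
import re


def choose_strategy(text):
    """Hypothetical heuristic: pick a chunking strategy from the text's shape."""
    # Assumed threshold: two or more "## " headers count as structured.
    if len(re.findall(r"(?m)^## ", text)) >= 2:
        return "section"
    # Assumed threshold: three or more sentence breaks count as prose.
    if len(re.findall(r"[.!?]\s+[A-Z]", text)) >= 3:
        return "sentence"
    # Anything else falls back to fixed-size character chunks.
    return "character"


print(choose_strategy("# Report\n## A\ntext\n## B\ntext"))  # section
print(choose_strategy("One. Two. Three. Four."))            # sentence
print(choose_strategy("id,name\n1,alpha"))                  # character
```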

For user-uploaded documents with no formatting guarantees, character-based chunking is often your safest bet. For well-structured internal documents, section-based chunking can provide superior results. Sentence-based chunking works well for most prose but can struggle with code or technical documents that use periods in unexpected ways.
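Abbreviations are a common case of those unexpected periods. This sketch uses the same regular expression as `chunk_by_sentence` and then tries one possible workaround: rejoining pieces that end in a known abbreviation. The sample text, the abbreviation list, and `split_sentences` are hypothetical.

```python
import re

PATTERN = r"(?<=[.!?])\s+"
ABBREVIATIONS = ("Dr.", "e.g.", "i.e.")  # assumed, deliberately incomplete list


def split_sentences(text):
    """Hypothetical helper: rejoin pieces split after a known abbreviation."""
    merged = []
    for piece in re.split(PATTERN, text):
        if merged and merged[-1].endswith(ABBREVIATIONS):
            merged[-1] += " " + piece  # previous break was not a sentence end
        else:
            merged.append(piece)
    return merged


text = "Dr. Lee measured latency, e.g. the p95. It improved."
print(len(re.split(PATTERN, text)))  # 4
print(len(split_sentences(text)))    # 2
```

A hand-written list only covers the abbreviations you anticipate, so treat it as a patch rather than a general solution.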

Remember that chunking is often an iterative process. Start with a simple approach, test it with your specific documents and use cases, then refine based on the quality of results you're getting from your RAG system.
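One lightweight way to test settings is to list phrases that a good answer depends on and count how many survive intact inside a single chunk. This is a sketch under that assumption; the sample text, phrases, sizes, and helper names are hypothetical.

```python
def chunk(text, size, overlap):
    """Hypothetical sliding-window chunker; assumes overlap < size."""
    step = size - overlap
    return [text[i:i + size] for i in range(0, max(len(text) - overlap, 1), step)]


def intact_phrases(text, phrases, size, overlap):
    """Count phrases that appear whole in at least one chunk."""
    chunks = chunk(text, size, overlap)
    return sum(any(phrase in c for c in chunks) for phrase in phrases)


# Hypothetical document and key phrases.
text = "Revenue grew this year. Engineers fixed many bugs. Trials enrolled new patients."
phrases = ["Revenue grew", "fixed many bugs", "new patients"]

for overlap in (0, 10):
    found = intact_phrases(text, phrases, size=40, overlap=overlap)
    print(f"overlap={overlap}: {found}/{len(phrases)}")
# overlap=0: 2/3
# overlap=10: 3/3
```

This only measures chunk boundaries, so it complements rather than replaces checking the answers your system actually returns.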

Downloads

  • Sample report (report.zip)

    Contains report.md, the fictional report this section searches.
