Now that we've covered the basics of RAG, text chunking, and embeddings, let's walk through the complete RAG pipeline step by step. This worked example shows how all the pieces fit together.

Step 1: Chunk Your Source Text

First, we take our source document and break it into manageable chunks. For this example, we'll use two simple text sections:

  • Section 1: Medical Research - "This year saw significant strides in our understanding of XDR-47, a 'bug' we have not seen before."
  • Section 2: Software Engineering - "This division dedicated significant effort to studying various infection vectors in our distributed systems"
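
Here's a minimal sketch of this step, assuming each section of the document starts with a line like "Section N: Title". That layout and the helper name chunk_by_section are illustrative assumptions, and your own documents may need a different splitting rule.

```python
import re

# Assumption: every section begins with a line like "Section N: Title".
DOCUMENT = """Section 1: Medical Research
This year saw significant strides in our understanding of XDR-47, a 'bug' we have not seen before.
Section 2: Software Engineering
This division dedicated significant effort to studying various infection vectors in our distributed systems"""


def chunk_by_section(text: str) -> list[str]:
    """Hypothetical helper: split text just before each 'Section N:' line."""
    # The lookahead keeps each heading attached to the text that follows it.
    parts = re.split(r"(?m)^(?=Section \d+:)", text)
    return [part.strip() for part in parts if part.strip()]


chunks = chunk_by_section(DOCUMENT)
print(len(chunks))                # 2
print(chunks[1].splitlines()[0])  # Section 2: Software Engineering
```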

Step 2: Generate Embeddings

Next, we convert each text chunk into numerical embeddings. To make this concept clear, let's imagine we have a perfect embedding model that always returns exactly two numbers, and we know what each number represents:

[Figure: Two text chunks pass through an imaginary embedding model, with arrows marking the medical and software engineering numbers.]

In our imaginary model:

  • First number: How much the text talks about the medical field
  • Second number: How much the text talks about software engineering

So our medical research section gets an embedding of [0.97, 0.34]: very medical, and somewhat software-related because of the word "bug". The software engineering section gets [0.30, 0.97]: very software-focused, with a small medical score because "infection vectors" has medical connotations.
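
Since our model is imaginary, we can stand in for it with a lookup table. In this sketch, embed is a hypothetical function that only knows our two chunks. A real embedding model would accept any text and return a much longer vector whose individual numbers have no labeled meaning.

```python
MEDICAL = ("This year saw significant strides in our understanding of "
           "XDR-47, a 'bug' we have not seen before.")
SOFTWARE = ("This division dedicated significant effort to studying various "
            "infection vectors in our distributed systems")

# Assumption: a fixed table replaces the model. Each vector is [medical, software].
IMAGINARY_MODEL = {
    MEDICAL: [0.97, 0.34],
    SOFTWARE: [0.30, 0.97],
}


def embed(text: str) -> list[float]:
    """Hypothetical stand-in for an embedding API call."""
    return list(IMAGINARY_MODEL[text])


embeddings = [embed(chunk) for chunk in (MEDICAL, SOFTWARE)]
print(embeddings)  # [[0.97, 0.34], [0.3, 0.97]]
```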

Normalization

Before we store these embeddings, they are normalized: each vector is divided by its magnitude (its length) so that the result has a magnitude of 1.0. This changes the vector's length but not its direction. Your embedding API typically handles this automatically, but it's important to understand that it happens.

[Figure: The medical and software embeddings scaled so each pair has magnitude 1.0, giving the normalized values below.]

After normalization, our embeddings become [0.944, 0.331] and [0.295, 0.955]. We can visualize these on a unit circle where each point lies exactly on the circle's edge.

[Figure: Unit circle with medicine and software axes and arrows of length 1.0 to Medical Research and Software Engineering.]
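
To see where those normalized numbers come from, here's a small sketch that divides each component by the vector's Euclidean length. The function name normalize is our own choice for illustration.

```python
import math


def normalize(vector: list[float]) -> list[float]:
    """Hypothetical helper: scale a vector to magnitude 1.0."""
    magnitude = math.hypot(*vector)  # square root of the sum of squares
    if magnitude == 0:
        raise ValueError("a zero vector has no direction to preserve")
    return [x / magnitude for x in vector]


medical = normalize([0.97, 0.34])
software = normalize([0.30, 0.97])
print([round(x, 3) for x in medical])   # [0.944, 0.331]
print([round(x, 3) for x in software])  # [0.295, 0.955]
```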

Step 3: Store in Vector Database

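The normalized embeddings get stored in a vector database, a specialized database optimized for storing, comparing, and searching through long lists of numbers like our embeddings. Each embedding stays linked to the chunk it came from, so a search can lead us back to the original text.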

[Figure: Medical Research embedding "0.944, 0.331" and Software Engineering embedding "0.295, 0.955" feed into a vector database.]
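
As a rough model of what gets stored, the sketch below keeps (vector, text) pairs in a plain list. InMemoryVectorStore is a hypothetical class rather than the API of any real vector database, and the section titles stand in for the full chunk text.

```python
from dataclasses import dataclass, field


@dataclass
class InMemoryVectorStore:
    """Hypothetical stand-in for a vector database."""

    records: list[tuple[list[float], str]] = field(default_factory=list)

    def add(self, vector: list[float], text: str) -> None:
        # Vectors are only comparable if they all have the same length.
        if self.records and len(vector) != len(self.records[0][0]):
            raise ValueError("all vectors must have the same dimension")
        self.records.append((list(vector), text))


store = InMemoryVectorStore()
store.add([0.944, 0.331], "Medical Research")
store.add([0.295, 0.955], "Software Engineering")
print(len(store.records))  # 2
```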

At this point, we pause. All the work so far has been preprocessing that happens ahead of time. Now we wait for a user to submit a query.

Step 4: Process User Query

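When a user asks a question like "I'm curious about the company. In particular, what did the software engineering dept do this year?", we run their query through the same embedding model. Using the same model matters, because vectors from different models can't be meaningfully compared.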

[Figure: The user question embedded by the imaginary embedding model as 0.1 for the medical field and 0.89 for software engineering.]

This query gets embedded as [0.1, 0.89] - low medical score, high software engineering score. After normalization, it becomes [0.112, 0.993].
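
The query goes through the same two operations as the chunks: embed, then normalize. A minimal sketch, assuming a hypothetical embed lookup in place of the real model:

```python
import math

QUESTION = ("I'm curious about the company. In particular, what did the "
            "software engineering dept do this year?")


def embed(text: str) -> list[float]:
    """Hypothetical stand-in for the model: it only knows this one question."""
    return {QUESTION: [0.1, 0.89]}[text]


def embed_query(text: str) -> list[float]:
    """Embed the query, then scale the result to magnitude 1.0."""
    vector = embed(text)
    magnitude = math.hypot(*vector)
    return [x / magnitude for x in vector]


query = embed_query(QUESTION)
print([round(x, 4) for x in query])  # [0.1117, 0.9937]
```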

Step 5: Find Similar Embeddings

Now we ask the vector database: "Find the stored embedding that's closest to this user query embedding." The database returns the software engineering section because it's the most similar.

[Figure: User query vector "0.1, 0.89" goes to the vector database, which returns "0.295, 0.955" for the software engineering section.]
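
One simple way to picture the search is a brute-force scan: score every stored vector against the query and keep the best. This sketch assumes the stored vectors are normalized, so ranking by dot product gives the same order as ranking by angle. The search function and its k parameter are hypothetical names.

```python
# Assumption: stored vectors are already normalized to magnitude 1.0.
RECORDS = [
    ([0.944, 0.331], "Medical Research"),
    ([0.295, 0.955], "Software Engineering"),
]


def search(query: list[float], records, k: int = 1):
    """Hypothetical brute-force search: return the k closest records."""
    def score(record):
        vector, _text = record
        return sum(q * v for q, v in zip(query, vector))  # dot product

    return sorted(records, key=score, reverse=True)[:k]


print(search([0.1, 0.89], RECORDS))  # [([0.295, 0.955], 'Software Engineering')]
```

Scanning every record is fine for a handful of chunks. Vector databases commonly add approximate nearest-neighbor indexes so they don't have to compare the query against everything.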

How Similarity Works: Cosine Similarity

Our vector database uses cosine similarity to decide which embeddings are most similar. Cosine similarity is the cosine of the angle between two vectors: the smaller the angle, the higher the score.

[Figure: Cosine similarity slide where the user query vector scores 0.983 with Software Engineering and 0.398 with Medical Research.]

Key points about cosine similarity:

  • Results range from -1 to 1
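  • Values close to 1 mean the vectors point in nearly the same direction (very similar)
  • Values close to 0 mean the vectors are nearly perpendicular (unrelated)
  • Values close to -1 mean the vectors point in nearly opposite directions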

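The calculation uses the dot product formula: cos(a) = (A · B) / (||A|| · ||B||), where a is the angle between vectors A and B, and ||A|| and ||B|| are their magnitudes. For normalized vectors both magnitudes are 1.0, so the formula reduces to the dot product A · B.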
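
Here's a direct translation of that formula into code, tried on a few made-up vectors chosen to hit the three landmark values. The name cosine_similarity is ours, not a specific library's function.

```python
import math


def cosine_similarity(a: list[float], b: list[float]) -> float:
    """Hypothetical helper: (A . B) / (||A|| * ||B||) for non-zero vectors."""
    if len(a) != len(b):
        raise ValueError("vectors must have the same dimension")
    dot = sum(x * y for x, y in zip(a, b))
    return dot / (math.hypot(*a) * math.hypot(*b))


# Made-up vectors that illustrate the range of results.
print(cosine_similarity([1.0, 0.0], [2.0, 0.0]))   # 1.0  (same direction)
print(cosine_similarity([1.0, 0.0], [0.0, 1.0]))   # 0.0  (perpendicular)
print(cosine_similarity([1.0, 0.0], [-1.0, 0.0]))  # -1.0 (opposite)
```

The first case shows that length doesn't matter: a vector twice as long in the same direction still scores 1.0.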

In our example, the user query has a cosine similarity of 0.983 with the software engineering chunk and only 0.398 with the medical research chunk. The software engineering chunk is clearly the better match.
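
You can check the comparison by hand from the raw embeddings. The symbols Q (query), S (software chunk), and M (medical chunk) are our own shorthand, magnitudes are rounded to four decimals, and the results come from these vectors rather than from the slide's figures.

$$
\cos(a_{QS}) = \frac{Q \cdot S}{\|Q\| \cdot \|S\|} = \frac{0.1 \times 0.30 + 0.89 \times 0.97}{0.8956 \times 1.0153} \approx \frac{0.8933}{0.9093} \approx 0.982
$$

$$
\cos(a_{QM}) = \frac{Q \cdot M}{\|Q\| \cdot \|M\|} = \frac{0.1 \times 0.97 + 0.89 \times 0.34}{0.8956 \times 1.0279} \approx \frac{0.3996}{0.9206} \approx 0.434
$$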

Cosine Distance

You'll often see "cosine distance" in vector database documentation. This is simply 1 - cosine similarity, so it ranges from 0 to 2 and reads like an ordinary distance:

  • Values close to 0 mean high similarity
  • Larger values mean less similarity
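
A short sketch of the conversion, computed from our raw example embeddings rather than the slide's scores. The helper name cosine_distance is an assumption for illustration.

```python
import math


def cosine_distance(a: list[float], b: list[float]) -> float:
    """Hypothetical helper: 1 - cosine similarity, for non-zero vectors."""
    dot = sum(x * y for x, y in zip(a, b))
    similarity = dot / (math.hypot(*a) * math.hypot(*b))
    return 1 - similarity


query = [0.1, 0.89]
print(round(cosine_distance(query, [0.30, 0.97]), 3))  # 0.018 (software chunk)
print(round(cosine_distance(query, [0.97, 0.34]), 3))  # 0.566 (medical chunk)
```

It's worth checking which of the two your database reports, since the best match has the highest similarity but the lowest distance.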

Step 6: Build the Final Prompt

Finally, we take the user's question and the most relevant text chunk we found, then combine them into a prompt for Claude:

[Figure: The question "How many bugs did engineers fix this year?" and the software engineering chunk feeding the prompt for Claude.]

The prompt includes both the user's question and the relevant context from our document, allowing Claude to provide an informed answer based on the specific information in our knowledge base.
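
One possible way to assemble that prompt is sketched below. The instruction wording, the tag names, and the build_prompt helper are all assumptions, so adjust them to suit your application.

```python
def build_prompt(question: str, chunks: list[str]) -> str:
    """Hypothetical helper: combine retrieved chunks with the user's question."""
    context = "\n\n".join(chunks)
    # Assumption: tags like these mark where the context and question start and end.
    return (
        "Answer the question using the context below.\n\n"
        f"<context>\n{context}\n</context>\n\n"
        f"<question>\n{question}\n</question>"
    )


prompt = build_prompt(
    "How many bugs did engineers fix this year?",
    ["This division dedicated significant effort to studying various "
     "infection vectors in our distributed systems"],
)
print(prompt)
```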

The Complete Flow

That's the entire RAG pipeline from start to finish:

  1. Chunk source documents
  2. Generate embeddings for each chunk
  3. Store embeddings in a vector database
  4. When a user asks a question, embed their query
  5. Find the most similar stored embeddings using cosine similarity
  6. Add the relevant chunks to a prompt with the user's question
  7. Send the enhanced prompt to Claude for a response
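
The seven steps can be sketched end to end as follows. Everything external is faked: embed is a lookup table holding our imaginary model's numbers, a list stands in for the vector database, and send_to_claude is a hypothetical placeholder that just returns the prompt it was given. Splitting on blank lines and the prompt wording are also assumptions.

```python
import math

MEDICAL = ("This year saw significant strides in our understanding of "
           "XDR-47, a 'bug' we have not seen before.")
SOFTWARE = ("This division dedicated significant effort to studying various "
            "infection vectors in our distributed systems")
QUESTION = ("I'm curious about the company. In particular, what did the "
            "software engineering dept do this year?")

# Assumption: a lookup table replaces the embedding model.
IMAGINARY_MODEL = {
    MEDICAL: [0.97, 0.34],
    SOFTWARE: [0.30, 0.97],
    QUESTION: [0.1, 0.89],
}


def embed(text: str) -> list[float]:
    """Hypothetical embedder that returns a normalized vector."""
    vector = IMAGINARY_MODEL[text]
    magnitude = math.hypot(*vector)
    return [x / magnitude for x in vector]


def send_to_claude(prompt: str) -> str:
    """Hypothetical placeholder: echoes the prompt instead of calling a model."""
    return prompt


def build_index(document: str) -> list[tuple[list[float], str]]:
    chunks = document.split("\n\n")                     # 1. chunk (assumed rule)
    return [(embed(chunk), chunk) for chunk in chunks]  # 2-3. embed and store


def answer(question: str, index: list[tuple[list[float], str]]) -> str:
    query = embed(question)                             # 4. embed the query
    # 5. For normalized vectors, the dot product equals cosine similarity.
    _, best_chunk = max(
        index, key=lambda record: sum(q * v for q, v in zip(query, record[0]))
    )
    prompt = f"Context:\n{best_chunk}\n\nQuestion:\n{question}"  # 6. build prompt
    return send_to_claude(prompt)                       # 7. send it


index = build_index(MEDICAL + "\n\n" + SOFTWARE)  # runs ahead of time
result = answer(QUESTION, index)                  # runs once per question
print(result)
```

Keeping build_index separate from answer mirrors the split between preprocessing and query time.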

Understanding this process and the math behind it will help you work effectively with vector databases and debug issues when your RAG system isn't returning the results you expect.