When building MCP servers, you need a way to test your functionality without connecting to a full application. The Python MCP SDK includes a built-in browser-based inspector that lets you debug and test your server in real-time.

Starting the Inspector

First, make sure your Python environment is activated (check your project's README for the exact command). Then run the inspector with:

```bash
mcp dev mcp_server.py
```

This starts a development server and gives you a local URL (typically on port 6277) to access the inspector in your browser.

Using the Inspector Interface

The screenshots here and the video show version 1 of the inspector, but mcp dev now starts version 2, which requires Node.js 22.19 or later. Version 2 differs in three ways:

  • You turn on the switch on your server's card instead of clicking "Connect"
  • The Tools tab lists your tools without a "List Tools" button
  • "Run Tool" is called "Execute Tool"
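
If you are unsure whether your Node.js install meets that minimum, a small check like the sketch below can tell you. It assumes the node executable is on your PATH and reports its version in the usual form (such as v22.19.0). The helper names are hypothetical and are not part of the SDK.

```python
import shutil
import subprocess

REQUIRED = (22, 19)  # minimum Node.js version for inspector version 2


def parse_node_version(text: str) -> tuple[int, int]:
    """Hypothetical helper: turn output such as 'v22.19.0' into (22, 19)."""
    major, minor = text.strip().lstrip("v").split(".")[:2]
    return int(major), int(minor)


def node_is_new_enough(text: str) -> bool:
    """Hypothetical helper: compare as integer tuples, not as strings."""
    return parse_node_version(text) >= REQUIRED


if __name__ == "__main__":
    node = shutil.which("node")  # None if node is not on PATH
    if node is None:
        print("node was not found on PATH")
    else:
        version = subprocess.run(
            [node, "--version"], capture_output=True, text=True, check=True
        ).stdout.strip()
        print(version, "is fine" if node_is_new_enough(version) else "is too old")
```

Comparing integers matters here: as plain strings, "22.2" would sort after "22.19" even though it is the older release.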

[Screenshot: the MCP inspector before connecting, with standard input/output transport, a "Connect" button, and status "Disconnected".]

When you first open the inspector, you'll see a "Connect" button on the left side. Click this to start your MCP server and load your tools.
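
To give a sense of what connecting involves, here is a rough sketch of the handshake messages an MCP client writes to a server over the standard input/output transport, where each JSON-RPC message occupies one line. It only builds the messages and is not the inspector's own code. The protocol version, client name, and encode helper are assumptions for illustration.

```python
import json


def encode(message: dict) -> bytes:
    """Hypothetical helper: serialize one message as a single line of JSON."""
    return (json.dumps(message) + "\n").encode("utf-8")


# Request: carries an id, so the server is expected to reply.
initialize = {
    "jsonrpc": "2.0",
    "id": 1,
    "method": "initialize",
    "params": {
        "protocolVersion": "2025-06-18",  # assumption: your client may use another
        "capabilities": {},
        "clientInfo": {"name": "example-client", "version": "0.1"},  # hypothetical
    },
}

# Notification: has no id, and is sent after the server's reply arrives.
initialized = {"jsonrpc": "2.0", "method": "notifications/initialized"}

for message in (initialize, initialized):
    print(encode(message).decode("utf-8"), end="")
```

Because the server's standard output carries these protocol messages, stray print calls in your server code can interfere with the connection. Sending debug output to standard error avoids that.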

Testing Your Tools

Once connected, look for the navigation bar with tabs such as Resources, Prompts, and Tools, and open the Tools tab.

Click "List Tools" to see all the tools your server provides. When you select a tool, the right panel shows a form with an input for each of that tool's parameters.

Running Tool Tests

For example, to test a document reading tool:

  • Select the read_doc_contents tool
  • Enter a document ID (like "deposition.md")
  • Click "Run Tool"

The inspector calls your tool and shows the result, including whether the call succeeded and any data it returned.

[Screenshot: running read_doc_contents on "deposition.md" in the MCP inspector shows Tool Result: Success and text starting "A report deposition covers".]
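
At the protocol level, running a tool corresponds to a tools/call request, and the result contains a list of content blocks plus an optional isError flag. A minimal sketch of that exchange follows. It assumes the read tool's parameter is named doc_id; the sample results and the summarize helper are made up for illustration.

```python
import json

call_request = {
    "jsonrpc": "2.0",
    "id": 3,
    "method": "tools/call",
    "params": {
        "name": "read_doc_contents",
        "arguments": {"doc_id": "deposition.md"},  # assumption: parameter name
    },
}


def summarize(result: dict) -> tuple[str, str]:
    """Hypothetical helper: return a status label and the joined text blocks."""
    status = "Error" if result.get("isError") else "Success"
    text = "\n".join(
        block["text"] for block in result["content"] if block["type"] == "text"
    )
    return status, text


# Assumption: placeholder results, not real output from your server.
ok = {"content": [{"type": "text", "text": "Sample document text."}]}
failed = {"content": [{"type": "text", "text": "No such document."}], "isError": True}

print(json.dumps(call_request))
print(summarize(ok))      # ('Success', 'Sample document text.')
print(summarize(failed))  # ('Error', 'No such document.')
```

It is worth trying a document ID that does not exist as well, so you can see how your tool reports failures.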

Testing Document Editing

You can also test tools that change data, such as the document editing tool:

  • Switch to the edit_document tool
  • Fill in the document ID, old text to replace, and new text
  • Run the tool to see if it succeeds
  • Use the read tool again to verify the changes were applied

[Screenshot: the edit_document form in the MCP inspector with doc_id "deposition.md", old_str "This", and new_str "A report", showing Tool Result: Success.]
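
The edit-then-read check can be sketched with plain functions standing in for the two tools. This assumes the documents live in an in-memory dictionary and that the edit uses str.replace; your server may work differently. The document text is a placeholder, and tool registration with the SDK is left out.

```python
# Assumption: in-memory store with placeholder text.
docs = {"deposition.md": "This deposition covers sample testimony."}


def read_doc_contents(doc_id: str) -> str:
    """Stand-in for the read tool."""
    if doc_id not in docs:
        raise ValueError(f"Doc with id {doc_id} not found")
    return docs[doc_id]


def edit_document(doc_id: str, old_str: str, new_str: str) -> None:
    """Stand-in for the edit tool; replaces every occurrence of old_str."""
    docs[doc_id] = read_doc_contents(doc_id).replace(old_str, new_str)


edit_document("deposition.md", "This", "A report")
print(read_doc_contents("deposition.md"))
# A report deposition covers sample testimony.

# No match: str.replace raises nothing and leaves the text unchanged.
edit_document("deposition.md", "missing text", "anything")
print(read_doc_contents("deposition.md"))
# A report deposition covers sample testimony.
```

The second call shows why the final read matters: an edit written this way succeeds even when old_str matches nothing, so a success status alone does not prove the document changed.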

Development Workflow

The inspector shows a history of your tool calls on the left side, making it easy to track what you've tested and repeat previous operations. This creates an efficient development loop where you can:

  • Make changes to your server code
  • Restart the inspector
  • Test your tools immediately
  • Verify the results
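
One way to picture this loop is as replaying the same sequence of calls against a freshly started server. The sketch below simulates that in plain Python. The start_server and replay helpers are hypothetical, the document text is a placeholder, and it assumes the server keeps documents only in memory.

```python
from typing import Any, Callable


def start_server() -> dict[str, Callable[..., Any]]:
    """Hypothetical stand-in for a restart: fresh state on every call."""
    docs = {"deposition.md": "This deposition covers sample testimony."}  # placeholder

    def read_doc_contents(doc_id: str) -> str:
        return docs[doc_id]

    def edit_document(doc_id: str, old_str: str, new_str: str) -> None:
        docs[doc_id] = docs[doc_id].replace(old_str, new_str)

    return {"read_doc_contents": read_doc_contents, "edit_document": edit_document}


# The calls to repeat after each code change, in order.
HISTORY = [
    ("edit_document", {"doc_id": "deposition.md", "old_str": "This", "new_str": "A report"}),
    ("read_doc_contents", {"doc_id": "deposition.md"}),
]


def replay(history: list[tuple[str, dict]]) -> list[Any]:
    """Hypothetical helper: restart, run each call, and collect the results."""
    tools = start_server()
    return [tools[name](**arguments) for name, arguments in history]


print(replay(HISTORY))
# [None, 'A report deposition covers sample testimony.']
```

With in-memory storage, a restart discards earlier edits, so repeat the whole sequence of calls rather than only the last one.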

The inspector becomes essential as your MCP servers grow more complex. Because you don't have to wire your server into a full application just to test basic functionality, you can iterate faster and catch problems earlier.