The Text Editor Tool is a built-in Claude tool for viewing and editing files. Unlike custom tools, where you write both the schema and the implementation, this tool comes with its schema: Claude already knows how to request text editor operations, and you only need to handle those requests.

What the Text Editor Tool Does

This tool lets Claude work with files and directories the way a software engineer would:

  • View file or directory contents
  • View specific ranges of lines in a file
  • Replace text in files
  • Create new files
  • Insert text at specific line numbers

How It Works

The Text Editor Tool differs from custom tools in that its JSON schema is built into Claude. Only the schema is built in, so you still need to provide the implementation.

[Figure: Each custom tool (add_duration_to_datetime, get_current_datetime, set_reminder) pairs a JSON schema with a function.]

When you create a custom tool, you write both sides: the schema that tells Claude about the tool and the function that does the work. With the Text Editor Tool, Claude already has the schema, but you must write the functions that handle its requests to view, edit, or create files.
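
A minimal sketch of the contrast, assuming the tool format of the Anthropic Messages API. The description text, the date_format parameter, and the body of get_current_datetime are hypothetical; they only illustrate how much you write for each kind of tool.

```python
from datetime import datetime

# Custom tool, side 1: a full JSON schema (date_format is a hypothetical parameter).
get_current_datetime_schema = {
    "name": "get_current_datetime",
    "description": "Return the current date and time as a formatted string.",
    "input_schema": {
        "type": "object",
        "properties": {"date_format": {"type": "string"}},
    },
}


# Custom tool, side 2: the function that does the work (hypothetical body).
def get_current_datetime(date_format="%Y-%m-%d %H:%M:%S"):
    return datetime.now().strftime(date_format)


# Text Editor Tool: only a type and a name, with no input_schema of your own.
# The file-handling functions are still yours to write.
text_editor_entry = {
    "type": "text_editor_20250728",
    "name": "str_replace_based_edit_tool",
}

# Both kinds of tool can sit in the same list.
tools = [get_current_datetime_schema, text_editor_entry]
```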

Setting Up the Tool

To use the Text Editor Tool, you need to provide the tool version that matches your model:

```python
# For Claude 4 and later models
text_editor = "text_editor_20250728"

# For earlier Claude models, use this line instead
# text_editor = "text_editor_20250124"
```

The rest of this lesson uses the version for Claude 4 and later, whose tool name is str_replace_based_edit_tool. With text_editor_20250124, the tool name is str_replace_editor instead, and there is an additional undo_edit command.

You'll also need to modify your chat function so that it accepts the text_editor version as a parameter and includes it in the model configuration sent with each request.
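
One way that change could look is sketched here, assuming the Anthropic Python SDK, where client.messages.create takes a tools list. The build_params helper, the "your-model-id" placeholder, and the max_tokens value are hypothetical, and other platforms may expect the tool entry in a different request field.

```python
# Each tool version has to be paired with its matching tool name.
TEXT_EDITOR_NAMES = {
    "text_editor_20250728": "str_replace_based_edit_tool",
    "text_editor_20250124": "str_replace_editor",
}


def build_params(messages, tools=None, text_editor=None):
    """Hypothetical helper: assemble the request arguments."""
    all_tools = list(tools or [])  # copy so the caller's list is not modified
    if text_editor:
        all_tools.append({"type": text_editor, "name": TEXT_EDITOR_NAMES[text_editor]})

    params = {
        "model": "your-model-id",  # placeholder: use a model that matches the version
        "max_tokens": 1000,        # assumed value
        "messages": messages,
    }
    if all_tools:
        params["tools"] = all_tools
    return params


def chat(client, messages, tools=None, text_editor=None):
    # Assumes client is an anthropic.Anthropic() instance.
    return client.messages.create(**build_params(messages, tools, text_editor))
```

Looking the name up from the version keeps the two values from drifting apart when you switch models.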

Tool Commands

When Claude wants to use the text editor, it sends back tool use requests with specific commands:

[Figure: Notebook cell in which run_tool handles the commands of the earlier str_replace_editor version: "view", "str_replace", "create", "insert", and "undo_edit".]
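
As a rough sketch, the input part of these requests might look like the following for the Claude 4 version. The paths and text values are made up, and the view_range, file_text, insert_line, and insert_text field names are assumptions to check against the documentation for your tool version.

```python
# Hypothetical tool inputs; the "command" key selects the operation.
example_inputs = [
    # View lines 1 to 10 of a file (view_range is an assumed, optional field).
    {"command": "view", "path": "./main.py", "view_range": [1, 10]},
    # Replace one exact string with another.
    {"command": "str_replace", "path": "./main.py", "old_str": "hi there", "new_str": "hello"},
    # Create a file with the given contents (file_text is an assumed field name).
    {"command": "create", "path": "./test.py", "file_text": "import main\n"},
    # Insert text after a line; 0 means the top of the file (assumed field names).
    {"command": "insert", "path": "./main.py", "insert_line": 0, "insert_text": "# greeting\n"},
]

commands = [item["command"] for item in example_inputs]
print(commands)  # ['view', 'str_replace', 'create', 'insert']
```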

Your implementation needs to handle all four commands: view, str_replace, create, and insert. Here's the basic structure for processing these requests:

python
def run_tool(tool_name, tool_input):
    if tool_name == "str_replace_based_edit_tool":
        command = tool_input.get("command", "")
        if command == "view":
            path = tool_input.get("path", "")
            return text_editor_tool.view(path)
        elif command == "str_replace":
            path = tool_input.get("path", "")
            old_str = tool_input.get("old_str", "")
            new_str = tool_input.get("new_str", "")
            return text_editor_tool.str_replace(path, old_str, new_str)
        # ... handle other commands
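
The dispatcher relies on a text_editor_tool object that does the file work. Here is a minimal sketch of what such a TextEditorTool class could look like. The base_dir restriction, the create and insert signatures, the line-number format, and the return messages are all assumptions for illustration, not the lesson's own implementation.

```python
import tempfile
from pathlib import Path


class TextEditorTool:
    """Hypothetical implementation that only touches files under base_dir."""

    def __init__(self, base_dir):
        self.base_dir = Path(base_dir).resolve()

    def _resolve(self, path):
        # Reject paths that end up outside base_dir, such as "../secret".
        full = (self.base_dir / path).resolve()
        if full != self.base_dir and self.base_dir not in full.parents:
            raise ValueError(f"Path is outside the base directory: {path}")
        return full

    def view(self, path, view_range=None):
        target = self._resolve(path)
        if target.is_dir():
            return "\n".join(sorted(p.name for p in target.iterdir()))
        lines = target.read_text(encoding="utf-8").splitlines()
        # Assumed convention: 1-indexed, inclusive, and -1 means end of file.
        start, end = view_range or (1, -1)
        end = len(lines) if end == -1 else min(end, len(lines))
        return "\n".join(f"{n}: {lines[n - 1]}" for n in range(max(start, 1), end + 1))

    def str_replace(self, path, old_str, new_str):
        target = self._resolve(path)
        text = target.read_text(encoding="utf-8")
        count = text.count(old_str)
        if count != 1:  # require a single match so the edit is unambiguous
            raise ValueError(f"Expected exactly one match, found {count}")
        target.write_text(text.replace(old_str, new_str), encoding="utf-8")
        return "Replaced 1 occurrence."

    def create(self, path, file_text):
        target = self._resolve(path)
        target.parent.mkdir(parents=True, exist_ok=True)
        target.write_text(file_text, encoding="utf-8")
        return f"Created {path}"

    def insert(self, path, insert_line, text):
        target = self._resolve(path)
        lines = target.read_text(encoding="utf-8").splitlines()
        if not 0 <= insert_line <= len(lines):
            raise ValueError(f"insert_line out of range: {insert_line}")
        # Insert after line insert_line; the file is rewritten with a final newline.
        lines[insert_line:insert_line] = text.splitlines()
        target.write_text("\n".join(lines) + "\n", encoding="utf-8")
        return f"Inserted text after line {insert_line}"


# Try all four commands in a throwaway directory.
with tempfile.TemporaryDirectory() as tmp:
    editor = TextEditorTool(tmp)
    editor.create("main.py", 'def hello():\n    print("hi there")\n')
    editor.str_replace("main.py", "hi there", "hello")
    editor.insert("main.py", 0, "# greeting")
    print(editor.view("main.py", [1, 2]))
# 1: # greeting
# 2: def hello():
```

Because the paths come from the model, confining them to one directory limits what a mistaken request can change.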

Example: File Analysis

Here's how the tool works in practice. When you ask Claude to "Write a one sentence description of the code in the ./main.py file", this happens:

[Figure: ToolUse, ToolResult, and Text parts. Claude receives a hello function that prints "hi there" and replies that the code prints a greeting.]

Claude sends a tool use request with {"command": "view", "path": "./main.py"}. Your server uses the TextEditorTool class to read the file and returns the contents. Claude then provides its analysis based on the code it read.
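
The server's half of that exchange can be sketched as follows, assuming the tool_use and tool_result block shapes of the Anthropic Messages API. The handle_view helper and the id value are hypothetical, and the file is read directly here (with no path checks) instead of through TextEditorTool to keep the example short.

```python
import tempfile
from pathlib import Path


def handle_view(block, base_dir):
    """Hypothetical helper: turn a view request into a tool_result block."""
    try:
        content = (Path(base_dir) / block["input"]["path"]).read_text(encoding="utf-8")
        is_error = False
    except OSError as exc:
        # Report the failure to Claude instead of crashing the conversation.
        content = f"Error: {exc}"
        is_error = True
    return {
        "type": "tool_result",
        "tool_use_id": block["id"],  # links this result to the request
        "content": content,
        "is_error": is_error,
    }


tool_use = {
    "type": "tool_use",
    "id": "toolu_example",  # made-up id; real ids come from the response
    "name": "str_replace_based_edit_tool",
    "input": {"command": "view", "path": "./main.py"},
}

with tempfile.TemporaryDirectory() as tmp:
    Path(tmp, "main.py").write_text('def hello():\n    print("hi there")\n', encoding="utf-8")
    result = handle_view(tool_use, tmp)

# The result goes back to Claude inside a user message.
follow_up = {"role": "user", "content": [result]}
```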

Practical Applications

The Text Editor Tool turns Claude into a code assistant that can:

  • Read existing code and provide analysis
  • Create new files and functions
  • Modify existing code
  • Set up test files
  • Refactor code across multiple files

For example, you could ask Claude to "write a function to calculate pi to the 5th digit in main.py, then create a test.py file to test it." Claude can read the existing file, add the new function, and create the test file with tests for it, all through a sequence of text editor commands that your code executes.
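
A multi-step task like this needs a loop that keeps running tools until Claude stops asking for them. The sketch below assumes dict responses with the stop_reason and content fields of the Anthropic Messages API. The run_conversation function, the max_turns limit, and the scripted stand-ins for the model and the tool runner are hypothetical.

```python
def run_conversation(chat, run_tool, messages, max_turns=10):
    """Hypothetical loop: call the model, run requested tools, repeat."""
    for _ in range(max_turns):
        response = chat(messages)
        messages.append({"role": "assistant", "content": response["content"]})
        if response["stop_reason"] != "tool_use":
            return messages  # Claude is no longer requesting tools

        # One response can contain several tool_use blocks; answer each of them.
        results = [
            {
                "type": "tool_result",
                "tool_use_id": block["id"],
                "content": run_tool(block["name"], block["input"]),
            }
            for block in response["content"]
            if block["type"] == "tool_use"
        ]
        messages.append({"role": "user", "content": results})
    raise RuntimeError("Stopped after max_turns without a final answer")


def request(block_id, tool_input):
    # Builds a scripted response that asks for one text editor operation.
    block = {"type": "tool_use", "id": block_id,
             "name": "str_replace_based_edit_tool", "input": tool_input}
    return {"stop_reason": "tool_use", "content": [block]}


# Scripted stand-in for the model: two tool requests, then a final text reply.
script = iter([
    request("t1", {"command": "view", "path": "main.py"}),
    request("t2", {"command": "create", "path": "test.py", "file_text": "import main\n"}),
    {"stop_reason": "end_turn", "content": [{"type": "text", "text": "Done."}]},
])
executed = []


def fake_run_tool(tool_name, tool_input):
    # Records the command instead of touching the file system.
    executed.append(tool_input["command"])
    return "ok"


history = run_conversation(lambda msgs: next(script), fake_run_tool,
                           [{"role": "user", "content": "Add tests for main.py"}])
print(executed)  # ['view', 'create']
```

The max_turns cap keeps the loop from running indefinitely if the model never produces a final reply.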

This lets you build development tools similar to code editors with integrated AI features, where you ask for a code change and it is applied directly to the files on your system.