The notebooks for this course aren't available here.

Building tools for Claude means solving several problems that aren't immediately obvious. When you want Claude to set reminders for future dates, you quickly discover that Claude may know the current date but doesn't always know the exact time, struggles with complex date arithmetic, and has no built-in way to set a reminder.

[Figure: In a chat, a user asks for a reminder for a doctor's appointment a week from Thursday, a goal that takes 3 to 4 custom tools.]

The solution is to create custom tools that handle these specific tasks. For a reminder system, you'll need three separate tools: one to get the current date and time, another to add durations to dates, and a third to actually set the reminder.

Why This Is Challenging

Claude has some limitations when it comes to time-based tasks:

  • Claude might know the current date, but not the exact time
  • Claude doesn't always handle time-based addition well, especially when looking many days into the future
  • Claude doesn't know how to set a reminder

[Figure: A user asks "Set a reminder for my doctor's appointment. It's a week from Thursday." and the AI replies "OK, I will remind you".]

The Tools You Need

To solve these problems, you'll create three dedicated tools:

  • Get the current date and time: Claude needs an accurate starting point for any date calculation
  • Add a duration to a date and time: Claude isn't reliable at date arithmetic, so code should do it
  • Set a reminder: Claude needs a function that actually creates the reminder
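
To see why the second tool is worth having, here is a minimal sketch of it that hands the arithmetic to Python's timedelta. The name add_duration_to_datetime, its parameters, the supported units, and the sample date are all assumptions for illustration.

```python
from datetime import datetime, timedelta

# Assumption: the tools exchange timestamps as strings in this format.
DATE_FORMAT = "%Y-%m-%d %H:%M:%S"


def add_duration_to_datetime(datetime_str, duration, unit="days"):
    """Hypothetical tool: add a duration to a timestamp and return the result."""
    if unit not in ("minutes", "hours", "days", "weeks"):
        raise ValueError(f"unit must be minutes, hours, days, or weeks, got {unit!r}")
    start = datetime.strptime(datetime_str, DATE_FORMAT)
    # The unit name doubles as the timedelta keyword, e.g. timedelta(days=10).
    return (start + timedelta(**{unit: duration})).strftime(DATE_FORMAT)


# Hypothetical "today" is Monday 2025-01-06. Thursday is 3 days away,
# so "a week from Thursday" is 3 + 7 = 10 days away.
print(add_duration_to_datetime("2025-01-06 09:00:00", 10))  # 2025-01-16 09:00:00
```

Claude still decides how many days to add, but month and year boundaries are handled by code rather than by the model.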

How Tool Functions Work

The tool system follows a specific flow between your server and Claude. You write functions that Claude can call when it needs additional information, and Claude receives the results to help formulate its response.

[Figure: Tool use flow marked with the code for each step, in order: JSON schema, ToolUse part, tool function, ToolResult part.]

The process involves several steps: writing the tool function, creating a JSON schema specification, calling Claude with that schema, running the tool when Claude requests it, and providing the results back to Claude.
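
The last two steps, running the tool and packaging its result, can be sketched without calling Claude at all. This assumes the toolUse and toolResult message shapes of the Bedrock Converse API; the run_tools helper, the TOOL_FUNCTIONS lookup table, and the sample request are hypothetical.

```python
import json
from datetime import datetime


def get_current_datetime(date_format="%Y-%m-%d %H:%M:%S"):
    return datetime.now().strftime(date_format)


# Hypothetical registry mapping tool names to the functions that implement them.
TOOL_FUNCTIONS = {"get_current_datetime": get_current_datetime}


def run_tools(content_parts):
    """Run every ToolUse part and return the matching ToolResult parts."""
    results = []
    for part in content_parts:
        if "toolUse" not in part:
            continue  # Skip text parts.
        tool_use = part["toolUse"]
        try:
            output = TOOL_FUNCTIONS[tool_use["name"]](**tool_use["input"])
            text, status = json.dumps(output), "success"
        except Exception as error:
            # Report the failure to Claude instead of crashing the server.
            text, status = f"{type(error).__name__}: {error}", "error"
        results.append({
            "toolResult": {
                # The ID ties this result to the request that produced it.
                "toolUseId": tool_use["toolUseId"],
                "content": [{"text": text}],
                "status": status,
            }
        })
    return results


# Hypothetical content from a Claude response that requests one tool call.
sample_parts = [
    {"text": "Let me check the current date."},
    {"toolUse": {
        "toolUseId": "tool-1",
        "name": "get_current_datetime",
        "input": {"date_format": "%Y-%m-%d"},
    }},
]
print(run_tools(sample_parts))
```

The returned parts would then go back to Claude as the content of the next user message.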

[Figure: Example get_weather tool function: it raises a ValueError if location is empty, then returns a weather API response as JSON.]
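
A function with that behavior might look like the sketch below. The URL, its location query parameter, the timeout, and the use of urllib are assumptions; substitute the endpoint of whichever weather service you use.

```python
import json
from urllib.parse import urlencode
from urllib.request import urlopen

# Hypothetical placeholder endpoint, not a real weather API.
WEATHER_URL = "https://example.com/weather"


def get_weather(location):
    # Fail early with a message Claude can act on.
    if not location:
        raise ValueError("location cannot be empty")
    # Assumption: the service takes the place name as a "location" parameter.
    query = urlencode({"location": location})
    with urlopen(f"{WEATHER_URL}?{query}", timeout=10) as response:
        return json.load(response)  # Parse the response body as JSON.
```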

Writing Tool Functions

Tool functions are plain Python functions that your server runs when Claude decides it needs additional information to help the user. The practices below help you write them effectively.

Best Practices

  • Use well-named, descriptive arguments (this becomes important later)
  • Validate the inputs, raising an error if they fail validation
  • Return meaningful errors - Claude will try to call your function a second time if it gets an error
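
As one way to apply all three practices, here is a minimal sketch of the reminder tool. The name set_reminder, its content and timestamp parameters, and the in-memory list standing in for real storage are hypothetical.

```python
from datetime import datetime

DATE_FORMAT = "%Y-%m-%d %H:%M:%S"  # Assumed timestamp format.
reminders = []  # Hypothetical stand-in for a database or calendar service.


def set_reminder(content, timestamp):
    """Hypothetical tool: store a reminder and return a confirmation."""
    if not content.strip():
        raise ValueError("content cannot be empty; describe what to remind the user about")
    try:
        remind_at = datetime.strptime(timestamp, DATE_FORMAT)
    except ValueError:
        # State the expected format so Claude can correct its next call.
        raise ValueError(
            f"timestamp must look like YYYY-MM-DD HH:MM:SS, got {timestamp!r}"
        ) from None
    reminders.append({"content": content, "remind_at": remind_at})
    return f"Reminder set for {timestamp}: {content}"
```

If Claude passes "next Thursday" as the timestamp, the error names both the expected format and the rejected value, which gives it enough to retry.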

[Figure: Notebook cells that create a boto3 client for bedrock-runtime, then define add_user_message, add_assistant_message and chat.]
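
Helpers with those names could be sketched as follows, assuming the client's converse method is used to call Claude. The function bodies, their parameters, and the create_client and to_parts helpers are assumptions and may differ from the notebook.

```python
def create_client(region_name):
    """Hypothetical helper: build the Bedrock runtime client."""
    import boto3  # Imported here so the message helpers load without boto3.

    return boto3.client("bedrock-runtime", region_name=region_name)


def to_parts(content):
    """Hypothetical helper: wrap a string as a text part, pass lists through."""
    return [{"text": content}] if isinstance(content, str) else content


def add_user_message(messages, content):
    messages.append({"role": "user", "content": to_parts(content)})


def add_assistant_message(messages, content):
    messages.append({"role": "assistant", "content": to_parts(content)})


def chat(client, model_id, messages, tools=None):
    """Send the conversation to Claude and return the reply's content parts."""
    params = {"modelId": model_id, "messages": messages}
    if tools:
        # Only include toolConfig when there are tool schemas to offer.
        params["toolConfig"] = {"tools": tools}
    response = client.converse(**params)
    return response["output"]["message"]["content"]
```

Accepting a list of parts as well as a string matters for tool use, because ToolUse and ToolResult parts are not plain text.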

Creating Your First Tool

Let's start with the simplest tool: getting the current date and time. This function takes a date format parameter and returns the current timestamp as a string in that format:

python
from datetime import datetime, timedelta

def get_current_datetime(date_format="%Y-%m-%d %H:%M:%S"):
    return datetime.now().strftime(date_format)

This function is short, but it follows most of the key principles: it has a descriptive name, takes a well-named parameter with a sensible default, and returns exactly what it promises. It does not yet validate its input.
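
Because strftime copies ordinary characters straight to its output, a meaningless format string comes back unchanged instead of raising an error. A minimal sketch of a validating variant follows; the rule that a format must contain at least one % directive is an assumption, and it is a coarse check rather than full format validation.

```python
from datetime import datetime


def get_current_datetime(date_format="%Y-%m-%d %H:%M:%S"):
    # Assumed rule: a usable format contains at least one "%" directive.
    if "%" not in date_format:
        raise ValueError(
            "date_format must contain strftime directives such as %Y-%m-%d, "
            f"got {date_format!r}"
        )
    return datetime.now().strftime(date_format)
```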

JSON Schema Specification

Once you have your function, you need to write a JSON Schema that describes it to Claude. This schema tells Claude what arguments the function requires and helps it understand when and how to use the tool.

[Figure: Notebook cell calling get_current_datetime with the date format "lkajsflkajsfd", whose output is "lkajsflkajsfd".]

JSON Schema is not just an LLM concept. It is a general-purpose format commonly used for data validation across many programming contexts, so there are plenty of online tools to help you generate schemas.

Schema Best Practices

  • Explain what the tool does, when to use it, and what it returns
  • Aim for 3 to 4 sentences in your descriptions
  • Provide detailed descriptions for parameters
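
Applied to get_current_datetime, these practices might produce a schema like the one below. The toolSpec and inputSchema wrapper assumes the Bedrock Converse API format, and the variable name and description wording are illustrative.

```python
# Hypothetical schema; the wrapper keys assume the Bedrock Converse API.
get_current_datetime_schema = {
    "toolSpec": {
        # Use the same name your server uses to look up the function.
        "name": "get_current_datetime",
        # What it does, when to use it, and what it returns.
        "description": (
            "Gets the current date and time on the server. "
            "Use it whenever a request depends on today's date or the exact time, "
            "such as scheduling a reminder. "
            "Returns a single string formatted according to date_format."
        ),
        "inputSchema": {
            # The JSON Schema itself: one property per function argument.
            "json": {
                "type": "object",
                "properties": {
                    "date_format": {
                        "type": "string",
                        "description": (
                            "A Python strftime format string, for example "
                            "%Y-%m-%d for the date only. "
                            "Defaults to %Y-%m-%d %H:%M:%S."
                        ),
                    }
                },
                # Empty because date_format has a default value.
                "required": [],
            }
        },
    }
}
```

The property name date_format matches the function's parameter exactly, so the arguments Claude sends can be passed straight to the function as keyword arguments.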

With your tool function written and schema defined, you're ready to integrate it with Claude and start building more sophisticated AI interactions that can handle real-world tasks like setting reminders.